Add a prompt to your MCP server

Lesson 9 · 8 min

An MCP server can offer a saved message as a prompt. Claude Code and the Claude app list an MCP server's prompts in a menu, so people can send a saved message without typing it out.

For example, a company's developers have built an MCP server with two tools, find_available_rooms and book_room, which Claude can call to find and book meeting rooms. The developers use the MCP server in Claude Code.

The developers hold a team meeting every few weeks, on a different day each time. Before each one, someone sends Claude nearly the same message:

Find an available room for eight people at 9:00 a.m. on March 1. If no room is available at 9:00, try 10:00, then 11:00. Book the first room you find, and tell me which room and time you booked.

Only the date changes from one meeting to the next, but whoever retypes the rest can easily leave out a step, such as trying 10:00 and 11:00. So the developers save the message on the MCP server as a prompt. To book the next meeting, a developer picks the prompt from Claude Code's list of commands, then types the date. Claude gets the whole message with the date filled in.

To add a prompt to your MCP server, write a function that returns the message, with a parameter for each part that changes, and put @mcp.prompt() on the line above it.

Add a prompt with the MCP Python SDK

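To turn the room booking message into a prompt, the developers copy the message into a function and put a parameter, day, where the date was. The setup lines at the top create the server with the SDK's MCPServer class and name it rooms. Skip them if your server file already defines mcp:

python
from mcp.server import MCPServer

# Setup: reuse your existing mcp object if you already have one.
mcp = MCPServer("rooms")


@mcp.prompt()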
def book_team_meeting(day: str) -> str:
    """Book the team meeting. Give the day as a date like 2027-03-01."""
    return (
        f"Find an available room for eight people at 9:00 a.m. on {day}. "
        "If no room is available at 9:00, try 10:00, then 11:00. "
        "Book the first room you find, "
        "and tell me which room and time you booked."
    )

The line @mcp.prompt() turns book_team_meeting into a prompt. The MCP Python SDK builds the prompt from three parts of the code:

  • The function's name, book_team_meeting, becomes the prompt's name.
  • The docstring, the text in triple quotes, becomes the prompt's description. Claude Code shows the description next to the prompt in the list of commands that opens when you type /.
  • The parameter day becomes the prompt's argument, an input that a person fills in each time the prompt runs. You can give a parameter a default value so that people can leave it out, but a date has no sensible default. So day has none, and a person must give a date.
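The sketch below shows one way those three parts can be read from a function, using only Python's standard library. It is an illustration, not the SDK's own code. The helper describe_prompt and the optional parameter people are hypothetical, the message is shortened, and @mcp.prompt() is left out so the sketch runs without the SDK.

```python
import inspect


# Hypothetical variant: "people" is added here to show a default value.
def book_team_meeting(day: str, people: str = "eight") -> str:
    """Book the team meeting. Give the day as a date like 2027-03-01."""
    return f"Find an available room for {people} people at 9:00 a.m. on {day}."


# Hypothetical helper, not part of the MCP Python SDK.
def describe_prompt(func) -> dict:
    parameters = inspect.signature(func).parameters.values()
    return {
        "name": func.__name__,  # the function's name
        "description": inspect.getdoc(func),  # the docstring
        "arguments": [
            # A parameter without a default value is required.
            {"name": p.name, "required": p.default is inspect.Parameter.empty}
            for p in parameters
        ],
    }


info = describe_prompt(book_team_meeting)
print(info["arguments"])
# [{'name': 'day', 'required': True}, {'name': 'people', 'required': False}]
```

A team size has a sensible default, so people can be left out. The date has none, so day stays required.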

Suppose a developer picks the prompt in Claude Code and types the date 2027-03-01. The MCP server then calls book_team_meeting with that date, and the function returns this text:

plaintext
Find an available room for eight people at 9:00 a.m. on 2027-03-01. If no room is available at 9:00, try 10:00, then 11:00. Book the first room you find, and tell me which room and time you booked.

Claude Code puts the text into the conversation as if the developer had typed it. Claude then calls find_available_rooms and book_room to find and book the room.
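The SDK handles this exchange for you, but it can help to see its rough shape. This minimal sketch imitates the prompts/get request and response from the MCP specification. The PROMPTS table and the handle_get_prompt function are hypothetical, the message is shortened, and error handling and optional fields are left out.

```python
def book_team_meeting(day: str) -> str:
    """Book the team meeting. Give the day as a date like 2027-03-01."""
    return f"Find an available room for eight people at 9:00 a.m. on {day}."


# Hypothetical lookup table that stands in for the SDK's list of prompts.
PROMPTS = {"book_team_meeting": book_team_meeting}


# Hypothetical handler, not the SDK's real implementation.
def handle_get_prompt(request: dict) -> dict:
    params = request["params"]
    func = PROMPTS[params["name"]]
    # Pass each argument to the parameter with the same name.
    text = func(**params.get("arguments", {}))
    # Wrap the returned text as a single message from the user.
    message = {"role": "user", "content": {"type": "text", "text": text}}
    return {
        "jsonrpc": "2.0",
        "id": request["id"],
        "result": {"resultType": "complete", "messages": [message]},
    }


request = {
    "jsonrpc": "2.0",
    "id": 1,
    "method": "prompts/get",
    "params": {
        "name": "book_team_meeting",
        "arguments": {"day": "2027-03-01"},
        "_meta": {
            "io.modelcontextprotocol/protocolVersion": "2026-07-28",
            "io.modelcontextprotocol/clientInfo": {
                "name": "example-client",
                "version": "1.0.0",
            },
            "io.modelcontextprotocol/clientCapabilities": {},
        },
    },
}
response = handle_get_prompt(request)
print(response["result"]["messages"][0]["content"]["text"])
# Find an available room for eight people at 9:00 a.m. on 2027-03-01.
```

The message's role is user, which matches how the text appears in the conversation: as if the developer had typed it.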

Run a prompt in Claude Code

When you type / in Claude Code, its list of commands shows the team meeting prompt as /rooms:book_team_meeting (MCP). Here, rooms is the name the developers gave the MCP server when they connected it to Claude Code, as shown in "Add an MCP server to Claude Code."

To run the prompt, a developer picks it from the list with the Tab key, which fills in the prompt's full name. Then the developer types the date and presses Enter:

plaintext
/mcp__rooms__book_team_meeting 2027-03-01

If the developer leaves out the date, Claude Code doesn't run the prompt and replies that the argument day is missing.
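As a rough model of this behavior, the sketch below builds the full name from the server name and the prompt name, then checks which required arguments are missing. Both helpers, command_name and missing_arguments, are hypothetical and are not Claude Code's own code. The sketch assumes values are matched to arguments in the order they are typed.

```python
# Hypothetical helper: follows the /mcp__<server>__<prompt> pattern shown above.
def command_name(server: str, prompt: str) -> str:
    return f"/mcp__{server}__{prompt}"


# Hypothetical helper. Assumption: values fill the arguments in order.
def missing_arguments(line: str, required: list[str]) -> list[str]:
    _command, *values = line.split()
    # Any required argument beyond the last typed value has no value.
    return required[len(values):]


command = command_name("rooms", "book_team_meeting")
print(command)  # /mcp__rooms__book_team_meeting
print(missing_arguments(f"{command} 2027-03-01", ["day"]))  # []
print(missing_arguments(command, ["day"]))  # ['day']
```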

Keep spaces out of argument values

Claude Code takes the text the developer types after the prompt's name and splits it at each space, so a value that contains a space needs quotes around it. Suppose a developer leaves out the quotes:

plaintext
/mcp__rooms__book_team_meeting next Monday

Claude Code gives book_team_meeting only the word next and drops Monday without a warning. The message then asks for a room on "next", which isn't a date.
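To see why Monday disappears, here is a minimal sketch of the splitting step. It uses Python's shlex module as a stand-in for Claude Code's parser, which may differ in its details, and the helper match_arguments is hypothetical.

```python
import shlex


# Hypothetical helper. Assumption: shlex splits roughly as Claude Code does.
def match_arguments(names: list[str], typed: str) -> dict[str, str]:
    values = shlex.split(typed)  # splits at spaces, except inside quotes
    # zip stops at the shorter list, so extra words are dropped silently.
    return dict(zip(names, values))


print(match_arguments(["day"], "next Monday"))  # {'day': 'next'}
print(match_arguments(["day"], '"next Monday"'))  # {'day': 'next Monday'}
print(match_arguments(["day"], "2027-03-01"))  # {'day': '2027-03-01'}
```

Without quotes, there are two values for one argument, and the second value has nowhere to go.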

So choose arguments whose values have no spaces, such as a date written as 2027-03-01, and say in the docstring how to write each value. If a value needs several words, ask for them joined with hyphens, such as design-review.
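One possible way to follow this advice is sketched below. The prompt book_meeting and its topic argument are hypothetical, and @mcp.prompt() is left out so the sketch runs without the SDK. The date check is an optional extra that rejects a value such as next.

```python
from datetime import date


# Hypothetical prompt. In an MCP server, @mcp.prompt() goes on the line above it.
def book_meeting(day: str, topic: str) -> str:
    """Book a meeting. Give the day as a date like 2027-03-01
    and the topic as words joined with hyphens, like design-review."""
    # Raises ValueError if day is not an ISO date, for example "next".
    date.fromisoformat(day)
    # Turn the hyphens back into spaces so the message reads naturally.
    words = topic.replace("-", " ")
    return f"Book a room for the {words} at 9:00 a.m. on {day}."


print(book_meeting("2027-03-01", "design-review"))
# Book a room for the design review at 9:00 a.m. on 2027-03-01.
```

How the error is shown depends on the client, so try a bad value in Claude Code before you rely on the check.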

Quick check

The developers add a second prompt, book_room_today, to the MCP server. The new prompt asks Claude to book a room for eight people later today. The message needs the start time. Which argument should book_room_today take?

Key takeaways

  • To add a prompt to your MCP server, write a function that returns the message people would otherwise type, with a parameter for each part that changes, and put @mcp.prompt() above it.
  • After you add a prompt to your MCP server, start a new Claude Code session so that Claude Code loads the new prompt. Then type /, pick the prompt from the list, and type the argument's value, such as the date, after it.
  • Choose arguments whose values have no spaces, so people don't need to type quotes.
  • Say in the docstring how to write each value, such as 2027-03-01 for a date.