Add a resource to your MCP server

Lesson 8 · 7 min

An MCP server can offer data, such as a document, as a resource. Claude Code and the Claude app show the MCP server's resources in a menu, so a person can pick one and attach it to a message.

A company has an MCP server that lets people book meeting rooms by asking Claude. The company is also planning a spring workshop and needs a room for each talk. The workshop's agenda lists the start and end time of every talk, and the event planners keep it in the company's booking system.

The developers could add an MCP tool that fetches agendas, and Claude would decide when to call that tool. But the person booking the rooms knows exactly what Claude needs and can hand it over. So the developers add the workshop's agenda to the MCP server as a resource.

In Claude Code, the person types @, picks the spring workshop agenda from a menu, and writes "Book a room for each talk." The agenda arrives with the message, so Claude knows when each talk starts and ends and can book the rooms.

To add a resource, write a function that returns the data people will attach. Then put @mcp.resource() on the line above the function and pass it the resource's address.

Write a resource with the MCP Python SDK

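Here's the agenda resource, written with version 2 of the MCP Python SDK. The setup lines at the top create the MCP server and the httpx2 client for api, and the booking system URL is hypothetical.

```python
import httpx2  # an HTTP library that comes with the SDK
from mcp.server import MCPServer

mcp = MCPServer("rooms")
api = httpx2.AsyncClient(base_url="https://booking.example.com")  # hypothetical URL

@mcp.resource("agenda://spring-workshop", mime_type="text/markdown")
async def spring_workshop_agenda() -> str:
    """Start and end time of each talk at the spring workshop."""
    response = await api.get("/events/spring-workshop/agenda")
    response.raise_for_status()  # stop if the booking system returns an error
    return response.text
```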

The line above the function, @mcp.resource(...), turns the function into a resource and gives it two things:

  • An address, agenda://spring-workshop, which every resource needs. Developers call it a URI. Whoever writes the MCP server picks the address, so it doesn't have to match anything in the booking system. The MCP specification says to start the address with something other than https://, unless an app could fetch the data straight from the web without the MCP server. The developers picked agenda:// because the data is an agenda.
  • A MIME type, text/markdown, which is a standard label that tells Claude Code the agenda is written in Markdown.
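The guidance about https:// can be written as a small check. This is a minimal sketch in plain Python, not part of the SDK: the helper name, its fetchable_from_web parameter, and the booking.example.com address are all hypothetical.

```python
from urllib.parse import urlsplit


def address_follows_guidance(uri: str, fetchable_from_web: bool) -> bool:
    """Hypothetical helper: True if the address's scheme fits how the data is reached."""
    scheme = urlsplit(uri).scheme  # the part before "://", such as "agenda"
    if not scheme:
        return False  # an address without a scheme isn't a usable URI
    # https:// fits only data an app could fetch without the MCP server.
    return scheme != "https" or fetchable_from_web


print(address_follows_guidance("agenda://spring-workshop", fetchable_from_web=False))  # True
# Hypothetical address that only the MCP server can reach.
print(address_follows_guidance("https://booking.example.com/agenda", fetchable_from_web=False))  # False
```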

When someone attaches the agenda, Claude Code asks the MCP server for the resource at that address. The MCP server runs the function, which calls api.get() to ask the booking system for the agenda. Then the MCP server sends back the agenda's text with its address and MIME type:

```json
{
  "uri": "agenda://spring-workshop",
  "mimeType": "text/markdown",
  "text": "# Spring workshop, March 12\n\n- 9:00-10:00 Opening talk\n- 10:30-12:00 Design talk\n- 13:00-14:30 Planning talk\n"
}
```
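That object travels inside a larger message. MCP uses JSON-RPC: the request's method is resources/read, and the reply carries the object in a list named contents. The SDK builds these messages for you, so this is only a simplified sketch of their shape. The reply_to helper, the request id, and the shortened agenda text are made up for illustration, and real messages can carry more fields.

```python
import json

# The request for the resource at that address (the id 1 is arbitrary).
request = {
    "jsonrpc": "2.0",
    "id": 1,
    "method": "resources/read",
    "params": {"uri": "agenda://spring-workshop"},
}


def reply_to(message: dict, text: str) -> dict:
    """Hypothetical helper: wrap the function's return value in a reply."""
    entry = {"uri": message["params"]["uri"], "mimeType": "text/markdown", "text": text}
    # The reply reuses the request's id so the two messages can be matched.
    return {"jsonrpc": "2.0", "id": message["id"], "result": {"contents": [entry]}}


reply = reply_to(request, "# Spring workshop, March 12\n")  # shortened agenda text
print(json.dumps(reply, indent=2))
```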

The function runs every time someone attaches the agenda. So when the planners update the agenda with a talk's new time, the next person who attaches it gets that time.
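This works because the fetch happens inside the function. Here's a minimal sketch of the difference, with no MCP server involved: a dictionary stands in for the booking system, fetch is a hypothetical stand-in for api.get(), and the planning talk's new time is made up.

```python
import asyncio

PATH = "/events/spring-workshop/agenda"

# Hypothetical stand-in for the booking system's stored agenda.
booking_system = {PATH: "13:00-14:30 Planning talk"}


async def fetch(path: str) -> str:
    """Hypothetical stand-in for api.get()."""
    return booking_system[path]


async def spring_workshop_agenda() -> str:
    """Fetch the agenda on every call."""
    return await fetch(PATH)


# A copy fetched once, as if the server loaded it at startup.
copy_from_startup = asyncio.run(fetch(PATH))

# The planners move the talk (made-up time).
booking_system[PATH] = "13:30-15:00 Planning talk"

latest = asyncio.run(spring_workshop_agenda())
print(copy_from_startup)  # 13:00-14:30 Planning talk
print(latest)  # 13:30-15:00 Planning talk
```

A function that returned the startup copy would keep handing out the old time until the MCP server restarted.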

The spring_workshop_agenda function returns only the spring workshop's agenda. For another event, the developers would add another function with its own address.
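One way to picture this is a table that maps each address to its function. The sketch below uses a hypothetical resource decorator in place of @mcp.resource(), so it isn't how the SDK is written. The autumn offsite, its address, and the fixed text both functions return are also made up.

```python
import asyncio
from collections.abc import Awaitable, Callable

Reader = Callable[[], Awaitable[str]]
resources: dict[str, Reader] = {}  # address -> function that returns the data


def resource(uri: str) -> Callable[[Reader], Reader]:
    """Hypothetical stand-in for @mcp.resource(): store the function under its address."""
    def register(func: Reader) -> Reader:
        resources[uri] = func
        return func
    return register


@resource("agenda://spring-workshop")
async def spring_workshop_agenda() -> str:
    return "# Spring workshop"  # fixed text in place of a booking system call


@resource("agenda://autumn-offsite")  # hypothetical second event
async def autumn_offsite_agenda() -> str:
    return "# Autumn offsite"  # fixed text in place of a booking system call


# Looking up an address runs only that address's function.
print(asyncio.run(resources["agenda://autumn-offsite"]()))  # prints "# Autumn offsite"
```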

Attach a resource in Claude Code

If your MCP server runs on your computer, Claude Code launches it with each session, so after you add the function, start a new Claude Code session. If your MCP server runs elsewhere, deploy the new code. Then type @, and the MCP server's resources show up next to your files. Pick one, and Claude Code attaches it to your message.
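An app finds out which resources exist by sending the MCP server a resources/list request, so a resource can appear in a menu only once the running server includes it in the reply. This sketch shows one way an app could turn that reply into menu entries; it isn't Claude Code's code. The menu_entries helper is hypothetical, and it's an assumption that the name and description come from the function's name and docstring.

```python
# Simplified result of a resources/list request.
listing = {
    "resources": [
        {
            "uri": "agenda://spring-workshop",
            "name": "spring_workshop_agenda",  # assumption: the function's name
            # Assumption: the function's docstring.
            "description": "Start and end time of each talk at the spring workshop.",
            "mimeType": "text/markdown",
        }
    ]
}


def menu_entries(result: dict, typed: str = "") -> list[str]:
    """Hypothetical helper: addresses that contain the text typed after @."""
    return [item["uri"] for item in result["resources"] if typed.lower() in item["uri"].lower()]


print(menu_entries(listing, "spring"))  # ['agenda://spring-workshop']
print(menu_entries(listing, "budget"))  # []
```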

Quick check

The planners update the spring workshop agenda in the booking system, moving the design talk from 10:30 to 11:00. Then someone in Claude Code attaches the agenda. What time does Claude see for the design talk?

Key takeaways

  • To add a resource, write a function that returns the data people will attach, such as an agenda, and put @mcp.resource() with an address above it.
  • Have the function fetch the data from the system that keeps it, such as a booking system, so each person who attaches the resource gets the latest version.
  • Unless your function checks who's asking, only add a resource if everyone who can connect to your MCP server is allowed to see the data it returns.
  • After you add a resource, start a new Claude Code session or deploy the new code, then type @ and pick the resource from the menu.