Add an MCP server to Claude Code

Lesson 4 · 15 min

The room booking MCP server now passes every test in the MCP Inspector. Next, the developers give Claude Code the MCP server's tools, so Claude can find and book rooms. One developer wants the tools in every project. The whole team wants the tools in the room booking repository, where the MCP server's code lives.

Adding an MCP server to Claude Code takes one command, claude mcp add. By default, that command saves the MCP server only for you, and only in the project you're in. Claude doesn't have the tools in your other projects, or in a teammate's clone of the repository.

The --scope option of claude mcp add picks where Claude Code saves the MCP server:

  • The file ~/.claude.json in your home folder, for you alone
  • The file .mcp.json in the project's root folder, for everyone who clones the repository

What Claude Code saves in either file is the command that starts the MCP server. Claude Code runs that command on your computer each time you start a session in a project where the MCP server is set up. The MCP server runs until you exit Claude Code. If the MCP server needs an API key, claude mcp add --env saves the key in the file too. Anyone who has the file can read that key.

Add an MCP server with --scope user to use it in all your projects, and with --scope project to share it with your team.

Choose who can use the MCP server

Before you add an MCP server, decide who should use it and in which projects. Then pass the matching scope to --scope:

| Scope | Who can use the MCP server? | Where is it saved? |
| --- | --- | --- |
| local (the default) | You, in one project | ~/.claude.json, under that project's path |
| user | You, in all your projects | ~/.claude.json |
| project | Everyone who clones the project | .mcp.json, in the project's root folder |

For the room booking MCP server, the developer who wants the tools in every project picks user scope. The team picks project scope, so everyone who clones the room booking repository can use the MCP server.

The scope is fixed once you add the MCP server. To change the scope, remove the MCP server with claude mcp remove and add it again with the new scope.
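A minimal sketch of that remove-and-add sequence, wrapped in a shell function. The name change_scope is a hypothetical helper, not a Claude Code command, and the sketch assumes the MCP server needs no extra options such as --env:

```shell
# change_scope is a hypothetical helper, not part of Claude Code.
# Usage: change_scope NAME OLD_SCOPE NEW_SCOPE SERVER_COMMAND...
change_scope() {
  name=$1
  old_scope=$2
  new_scope=$3
  shift 3  # What remains in "$@" is the command that starts the MCP server.

  # Add the new entry only if removing the old one succeeded.
  claude mcp remove "$name" --scope "$old_scope" &&
    claude mcp add --scope "$new_scope" "$name" -- "$@"
}
```

For example, change_scope rooms local user followed by the MCP server's start command would move rooms from local scope to user scope. You type the start command again because removing the entry deletes the saved copy.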

Quick check

A developer is about to add an MCP server that searches her team's help articles. She wants Claude to have the MCP server's tools in every project she works on. Her teammates won't use the MCP server. Which scope should she pass to --scope?

Add the MCP server for yourself at user scope

At user scope, Claude Code runs the command that starts the MCP server in each project you open. That command has to work from any folder. The developer who wants the tools in every project adds the room booking MCP server like this:

bash
claude mcp add --scope user rooms -- \
  uvx --from "mcp[cli]==2.4.0" mcp run /path/to/server.py

The lone -- after rooms splits the command in two. Everything before the split is for Claude Code itself: the scope and the name rooms, which labels the MCP server's tools. Everything after the split is the command that starts the MCP server. Two details let that start command work from any folder:

  • The uvx part installs the MCP Python SDK in a temporary environment, so the MCP server neither needs nor changes anything in the project you open. The ==2.4.0 part pins the version the developers tested, and the [cli] part adds the SDK's command-line tools.
  • The full path to the MCP server's file lets the SDK's mcp run command find the file from any project. In the command, /path/to/server.py stands in for that path on your computer.
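To see where the lone -- falls, here is a rough model of the split. The function split_at_dashes is a hypothetical illustration of the convention, not Claude Code's actual argument parser:

```shell
# split_at_dashes is a hypothetical illustration, not Claude Code's parser.
split_at_dashes() {
  own=""
  # Collect arguments until the lone --.
  while [ "$#" -gt 0 ] && [ "$1" != "--" ]; do
    own="$own $1"
    shift
  done
  # Drop the -- itself, if there is one.
  if [ "$#" -gt 0 ]; then
    shift
  fi
  printf 'Claude Code:%s\n' "$own"
  printf 'Server command: %s\n' "$*"
}

split_at_dashes --scope user rooms -- \
  uvx --from "mcp[cli]==2.4.0" mcp run /path/to/server.py
# Claude Code: --scope user rooms
# Server command: uvx --from mcp[cli]==2.4.0 mcp run /path/to/server.py
```

Because --from lands after the split, it belongs to uvx rather than to Claude Code. The quotes around mcp[cli]==2.4.0 keep the shell from treating the square brackets as a filename pattern.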

To get uvx, install uv, a Python package manager from Astral.

If your MCP server needs another package, such as requests, add --with requests after uvx. Otherwise, the temporary environment won't have that package, even if you installed the package with pip.
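As a sketch, assuming the MCP server imports requests and no rooms entry exists yet at user scope, the option goes after the lone --, right after uvx. The function name add_rooms_with_requests is hypothetical:

```shell
# add_rooms_with_requests is a hypothetical helper.
# Assumption: the MCP server imports the requests package.
# Usage: add_rooms_with_requests /path/to/server.py
add_rooms_with_requests() {
  # --with is a uvx option, so it belongs after the lone --.
  claude mcp add --scope user rooms -- \
    uvx --with requests --from "mcp[cli]==2.4.0" mcp run "$1"
}
```

For more than one extra package, repeat --with once per package.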

Check that the MCP server connects

In your terminal, claude mcp add replies with two lines. The first starts with Added:

plaintext
Added stdio MCP server rooms with command: uvx --from mcp[cli]==2.4.0 mcp run /path/to/server.py to user config

The second starts with File modified: and gives the full path of the file Claude Code wrote, ~/.claude.json in your home folder.

The word Added means only that Claude Code saved the command that starts the MCP server. Claude Code hasn't run that command yet, so a wrong path would show up only mid-session, when Claude doesn't have the tools. To find out whether the MCP server starts, run claude mcp list, which tries to connect to every MCP server and shows each one's status:

| What does claude mcp list show? | What does the status mean? |
| --- | --- |
| ✔ Connected | The MCP server started and is ready to use. |
| ✘ Failed to connect | The MCP server didn't start. |

When the MCP server fails, the line that claude mcp list prints doesn't say what went wrong. For a wrong path, the line reads:

plaintext
rooms: uvx --from mcp[cli]==2.4.0 mcp run /path/to/server.py - ✘ Failed to connect — CONNECTION_CLOSED: Connection closed

To see the real error, run the MCP server's command yourself. That's the part of your claude mcp add command after the lone --:

bash
uvx --from "mcp[cli]==2.4.0" mcp run /path/to/server.py

If the MCP server's file isn't at that path, the output names the problem:

plaintext
File not found: /path/to/server.py
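You can also catch a wrong path before you add the MCP server at user scope. This sketch assumes macOS or Linux, where a full path starts with /, and check_server_path is a hypothetical name:

```shell
# check_server_path is a hypothetical helper.
# Assumption: full paths start with / (macOS or Linux).
check_server_path() {
  # User scope needs a full path, because the command runs from any folder.
  case $1 in
    /*) ;;
    *)
      echo "Not a full path: $1" >&2
      return 1
      ;;
  esac

  # The path must point to an existing file.
  if [ ! -f "$1" ]; then
    echo "No file at: $1" >&2
    return 1
  fi
}
```

The check covers only the path. An error inside the MCP server's code still shows up only when you run the command.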

Inside a Claude Code session, the /mcp command marks each MCP server with ✔ if it's connected or ✘ if it failed to connect.
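Outside a session, a script could check one MCP server's status by searching the claude mcp list output. This sketch assumes a connected line has the same shape as the failed one, starting with the name and a colon and then showing Connected. That format may change between versions, and is_connected is a hypothetical name:

```shell
# is_connected is a hypothetical helper.
# Assumption: each status line looks like "NAME: COMMAND - STATUS".
# Usage: is_connected rooms && echo "rooms is ready"
is_connected() {
  # Succeeds only if NAME's line contains the word Connected.
  # "Failed to connect" and "Connection closed" don't match this pattern.
  claude mcp list | grep "^$1: .* Connected" >/dev/null
}
```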

Share the MCP server with your team at project scope

At project scope, claude mcp add saves the MCP server in the .mcp.json file in the project's root folder. The team commits that file, so every clone of the repository has it. In the room booking repository's root folder, a developer runs:

bash
claude mcp add --scope project rooms -- \
  uvx --from "mcp[cli]==2.4.0" mcp run path/to/server.py

This time the path is relative, so the command that starts the MCP server works wherever a teammate cloned the repository. Each time a teammate starts a session in the repository, Claude Code runs that command on the teammate's computer.

What each teammate needs

For the MCP server to work on a teammate's computer, that teammate needs to:

  • Install uv.
  • Run the booking API that the MCP server calls.
  • Start claude in the repository's root folder. From a subfolder, Claude Code looks for path/to/server.py inside that subfolder, and the MCP server fails to connect.
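The first and third requirements can be checked with a short script before starting a session. The name check_setup is hypothetical, and the sketch leaves out the booking API because that check depends on how the team runs it:

```shell
# check_setup is a hypothetical helper. It doesn't check the booking API.
# Usage: check_setup path/to/server.py && claude
check_setup() {
  failed=0

  # uvx comes with uv.
  if ! command -v uvx >/dev/null 2>&1; then
    echo "uvx not found: install uv" >&2
    failed=1
  fi

  # A relative path resolves against the current folder.
  if [ ! -f "$1" ]; then
    echo "$1 not found from $(pwd): start in the repository's root folder" >&2
    failed=1
  fi

  return "$failed"
}
```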

Approve the MCP server

Normally, Claude Code won't start a repository's MCP server in an interactive session until you approve it. So the first time a teammate starts an interactive session in the repository, Claude Code asks the teammate to approve the MCP server. Until the teammate approves, claude mcp list shows ⏸ Pending approval. Running claude -p with a single prompt skips this approval and starts project MCP servers right away.
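Because claude -p doesn't ask, you might add your own review step in a repository you haven't read yet. One possible sketch, where review_then_prompt is a hypothetical name and you run it from the repository's root folder:

```shell
# review_then_prompt is a hypothetical helper, not a Claude Code feature.
# Assumption: the current folder is the repository's root folder.
# Usage: review_then_prompt "Which rooms are free today?"
review_then_prompt() {
  if [ -f .mcp.json ]; then
    # Show the commands that claude -p would start without asking.
    cat .mcp.json
    printf 'Let Claude Code run these commands? [y/N] '
    read -r answer || return 1
    # Anything other than y stops here.
    [ "$answer" = "y" ] || return 1
  fi
  claude -p "$1"
}
```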

When two scopes save the same name

Inside the repository, the developer who added rooms at user scope now has two entries named rooms. Claude Code uses only one, picking the first available entry in this order: local, project, user. So in an interactive session inside the repository, the team's rooms entry wins once the developer approves it. Until then, Claude Code uses the developer's own entry.
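That order can be sketched as a small lookup. The function pick_scope is a hypothetical model of the rule, not Claude Code's own code, and it assumes you list project only once the project entry is approved:

```shell
# pick_scope is a hypothetical model of the order: local, project, user.
# Assumption: the arguments are the scopes with a usable entry for one name.
pick_scope() {
  for scope in local project user; do
    for entry in "$@"; do
      if [ "$entry" = "$scope" ]; then
        echo "$scope"  # The first match in priority order wins.
        return 0
      fi
    done
  done
  return 1  # No scope has an entry with this name.
}

pick_scope user          # Before approval: prints user
pick_scope user project  # After approval: prints project
```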

Keep API keys out of the shared .mcp.json file

Your own system's API probably needs an API key. Suppose the room booking MCP server reads its API key from the environment variable ROOMS_API_KEY.

Save the API key at user scope

At user scope, --env saves the API key in ~/.claude.json in your home folder. Because that file sits outside the repository, it never gets committed with the project. Remove the rooms entry you added for yourself earlier, then add rooms again with --env. YOUR_KEY stands for your real API key:

bash
claude mcp remove rooms --scope user
claude mcp add --env ROOMS_API_KEY=YOUR_KEY --scope user rooms -- \
  uvx --from "mcp[cli]==2.4.0" mcp run /path/to/server.py
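If the key is already in a shell variable, you could pass it from there instead of typing it into the command. This sketch assumes ROOMS_API_KEY is set and the old rooms entry is removed. The name add_rooms_with_key is hypothetical:

```shell
# add_rooms_with_key is a hypothetical helper.
# Assumption: ROOMS_API_KEY holds your real API key.
# Usage: add_rooms_with_key /path/to/server.py
add_rooms_with_key() {
  # Refuse to save an entry with an empty key.
  if [ -z "${ROOMS_API_KEY:-}" ]; then
    echo "Set ROOMS_API_KEY first" >&2
    return 1
  fi

  # Double quotes let the shell expand the variable to the real key.
  claude mcp add --env "ROOMS_API_KEY=$ROOMS_API_KEY" --scope user rooms -- \
    uvx --from "mcp[cli]==2.4.0" mcp run "$1"
}
```

The shell expands the variable before Claude Code sees the command, so the real key still ends up in ~/.claude.json.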

Leave the API key out at project scope

At project scope, --env would write the API key into .mcp.json, a file that everyone who clones the repository can read. Instead, open .mcp.json and, in the empty env field of the rooms entry, set ROOMS_API_KEY to the placeholder ${ROOMS_API_KEY}:

json
{
  "mcpServers": {
    "rooms": {
      "type": "stdio",
      "command": "uvx",
      "args": ["--from", "mcp[cli]==2.4.0", "mcp", "run", "path/to/server.py"],
      "env": { "ROOMS_API_KEY": "${ROOMS_API_KEY}" }
    }
  }
}

That way, .mcp.json contains only the variable's name. Each teammate sets the environment variable ROOMS_API_KEY to a personal API key in the shell before starting Claude Code:

bash
export ROOMS_API_KEY=YOUR_KEY
claude

When the session starts, Claude Code replaces ${ROOMS_API_KEY} with that API key. If a teammate hasn't set ROOMS_API_KEY, the MCP server gets the text ${ROOMS_API_KEY} in place of an API key. In that case, claude mcp list shows the warning Missing environment variables: ROOMS_API_KEY.
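To avoid starting a session without the key, a teammate could wrap claude in a small guard. This is a sketch, and start_claude is a hypothetical name:

```shell
# start_claude is a hypothetical wrapper, not a Claude Code command.
# Usage: start_claude
start_claude() {
  # Stop early instead of sending the placeholder text as an API key.
  if [ -z "${ROOMS_API_KEY:-}" ]; then
    echo "Set ROOMS_API_KEY before starting Claude Code" >&2
    return 1
  fi

  # Only exported variables reach programs that the shell starts.
  export ROOMS_API_KEY
  claude "$@"
}
```

The export line covers the case where a teammate set the variable without exporting it, so Claude Code wouldn't have seen it.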

Quick check

A team's MCP server translates text by calling a translation service's API. The MCP server reads the service's API key from the environment variable TRANSLATE_KEY, and each developer has a personal API key. What should the env field in the team's shared .mcp.json contain?

Key takeaways

  • Add your MCP server with --scope user to use it in all your projects, or with --scope project to share it with everyone who clones the repository.
  • Make sure the command that starts your MCP server works wherever Claude Code runs it, and run claude mcp list to check that your MCP server connects.
  • Keep API keys out of .mcp.json by writing an environment variable placeholder, such as ${ROOMS_API_KEY}, in place of each key.
  • Review each change to .mcp.json as carefully as code, because the file holds commands that Claude Code runs on your computer.