Choose between MCP tools, resources, and prompts

Lesson 7 · 10 min

MCP tools let Claude take actions and fetch data, but an MCP server can also offer resources and prompts. A resource is read-only data, such as a document, and a prompt is a saved message.

Claude Code and the Claude app can each connect to your MCP server and ask it to list its tools, resources, and prompts. The tools go to Claude, so a person can ask Claude to use a tool but can't run one directly like a command. Resources and prompts show up in menus, where the person can attach a resource to a message or send a prompt instead of typing it out.
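
MCP messages use JSON-RPC 2.0, and each kind of item has its own list method. Here's a minimal sketch of the three requests an app might send. The method names come from the MCP specification. The list_requests helper and the id values are made up for illustration.

```python
import json

# MCP list methods, paired with who uses the results.
LIST_METHODS = {
    "tools/list": "Claude",
    "resources/list": "a person, through a menu",
    "prompts/list": "a person, through a menu",
}


def list_requests():
    """Hypothetical helper: build one JSON-RPC request per list method."""
    return [
        {"jsonrpc": "2.0", "id": request_id, "method": method}
        for request_id, method in enumerate(LIST_METHODS, start=1)
    ]


for request in list_requests():
    print(json.dumps(request), "->", LIST_METHODS[request["method"]])
```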

To see why you'd want more than tools, suppose a company has an MCP server that lets staff book meeting rooms by asking Claude. The MCP server has two tools:

  1. find_available_rooms lists the rooms that are available at a given time.
  2. book_room books a room.
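
Here's a minimal sketch of those two tools: the definitions Claude reads, and the functions behind them. The name, description, and inputSchema fields follow the MCP specification. The room names, the seat counts, and the in-memory bookings are sample data standing in for a real calendar system.

```python
# Sample rooms and an in-memory set replace a real calendar.
ROOMS = {"Cedar": 4, "Maple": 10}  # room name -> seats
bookings = set()  # holds (room, day, hour) tuples


def find_available_rooms(day, hour, people=1):
    """Return the rooms that seat enough people and have no booking at that hour."""
    return [
        room
        for room, seats in ROOMS.items()
        if seats >= people and (room, day, hour) not in bookings
    ]


def book_room(room, day, hour):
    """Book a room, or raise ValueError if it isn't available."""
    if room not in find_available_rooms(day, hour):
        raise ValueError(f"{room} is not available on {day} at {hour}:00")
    bookings.add((room, day, hour))
    return f"Booked {room} on {day} at {hour}:00"


# What Claude sees for each tool.
TOOLS = [
    {
        "name": "find_available_rooms",
        "description": "Find rooms that are available for one hour and seat enough people.",
        "inputSchema": {
            "type": "object",
            "properties": {
                "day": {"type": "string", "format": "date"},
                "hour": {"type": "integer"},
                "people": {"type": "integer", "default": 1},
            },
            "required": ["day", "hour"],
        },
    },
    {
        "name": "book_room",
        "description": "Book a room at a given time.",
        "inputSchema": {
            "type": "object",
            "properties": {
                "room": {"type": "string"},
                "day": {"type": "string", "format": "date"},
                "hour": {"type": "integer"},
            },
            "required": ["room", "day", "hour"],
        },
    },
]

print(book_room("Cedar", "2027-03-12", 10))    # Booked Cedar on 2027-03-12 at 10:00
print(find_available_rooms("2027-03-12", 10))  # ['Maple']
```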

The company also keeps an agenda for each of its events, listing the time of every session. A staff member planning the spring workshop wants Claude to book a room for each session. The developers could add a tool that searches the agendas, but then Claude has to work out which agenda the staff member means. The staff member already knows, so the developers add each agenda as a resource.

In the Claude app, the staff member picks the spring workshop agenda from a menu and writes, "Book a room for each session." The agenda arrives with the message, so Claude reads the session times and books the rooms.
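
The attach step can be sketched like this. The uri, name, and mimeType fields are ones MCP uses to describe a resource. The second event and the attach helper are hypothetical, and a real app may lay out the combined message differently.

```python
# The fall offsite agenda is hypothetical.
AGENDA_TEXT = {
    "agenda://spring-workshop": (
        "# Spring workshop, March 12\n\n"
        "- 9:00-10:00 Opening talk\n"
        "- 10:30-12:00 Design talk\n"
        "- 13:00-14:30 Planning talk\n"
    ),
    "agenda://fall-offsite": "- 10:00 Kickoff",
}

# The entries an app could show in its menu.
RESOURCES = [
    {"uri": "agenda://spring-workshop", "name": "Spring workshop agenda",
     "mimeType": "text/markdown"},
    {"uri": "agenda://fall-offsite", "name": "Fall offsite agenda",
     "mimeType": "text/markdown"},
]


def attach(picked_name, message):
    """Hypothetical helper: put the picked resource's text ahead of the message."""
    resource = next(r for r in RESOURCES if r["name"] == picked_name)
    return f"{AGENDA_TEXT[resource['uri']]}\n\n{message}"


sent = attach("Spring workshop agenda", "Book a room for each session.")
print(sent)
```

The person's pick decides which agenda gets read, so Claude never has to search for it.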

Add tools to your MCP server for what Claude does and looks up, and add resources and prompts for what a person gives Claude.

How tools, resources, and prompts differ

The MCP specification separates tools, resources, and prompts by who decides to use them. Here's who does what in Claude Code:

  • Claude calls tools. Claude reads each tool's description and calls the tool when a task needs it.
  • A person attaches resources. The person types @ and picks a resource, and Claude Code adds the resource's contents to the message.
  • A person sends prompts. The person types / and picks a prompt from the list of commands, and Claude Code adds the saved message to the conversation. A prompt can also have blanks for short values, such as a date.

There's one exception: Claude can also find and read resources itself, because Claude Code has built-in tools for listing and reading them. Claude might not go looking for a given resource, though, so attaching it is how you make sure Claude has it.
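
Whoever makes the decision, the app is the one that sends the request to your MCP server. Here's a minimal sketch of the request for each kind of item. The methods and the shape of params follow the MCP specification. The make_request helper, the URI, the prompt name team_meeting, and the argument names and values are assumptions.

```python
import json


def make_request(request_id, method, params):
    """Hypothetical helper: wrap a method and its params in JSON-RPC 2.0."""
    return {"jsonrpc": "2.0", "id": request_id, "method": method, "params": params}


# Claude decides to call a tool. The "time" argument is an assumption.
call_tool = make_request(1, "tools/call", {
    "name": "find_available_rooms",
    "arguments": {"time": "Mon 10:00"},
})

# A person attaches a resource, or Claude reads it. The URI is hypothetical.
read_resource = make_request(2, "resources/read", {"uri": "agenda://spring-workshop"})

# A person picks a prompt and fills in its blank. The names are hypothetical.
get_prompt = make_request(3, "prompts/get", {
    "name": "team_meeting",
    "arguments": {"date": "next Monday"},
})

for request in (call_tool, read_resource, get_prompt):
    print(json.dumps(request))
```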

To add a resource or a prompt, you write a function in your MCP server's code that returns the data or the message. For example, an agenda's function returns the agenda's current text, so whoever attaches it gets the latest session times. Later lessons show how to write both a resource and a prompt.
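
As a preview, here's a minimal sketch of one function of each kind, assuming the agenda lives in a text file. The return values follow the MCP result shapes for reading a resource and getting a prompt. The function names, the URI, the file, and the date blank are hypothetical, and an MCP SDK would usually build these result shapes for you.

```python
import tempfile
from pathlib import Path

# Assumption: a temporary text file stands in for the real agenda.
agenda_file = Path(tempfile.mkdtemp()) / "spring-workshop.txt"
agenda_file.write_text("09:00 Welcome", encoding="utf-8")


def read_agenda():
    """Hypothetical resource function: read the file on every call."""
    return {"contents": [{
        "uri": "agenda://spring-workshop",
        "mimeType": "text/plain",
        "text": agenda_file.read_text(encoding="utf-8"),
    }]}


def team_meeting_prompt(date):
    """Hypothetical prompt function: fill the date blank in a saved message."""
    text = f"Book a room for our team meeting on {date} at 10 a.m."
    return {"messages": [{"role": "user", "content": {"type": "text", "text": text}}]}


before = read_agenda()["contents"][0]["text"]
agenda_file.write_text("09:30 Welcome", encoding="utf-8")  # the agenda changes
after = read_agenda()["contents"][0]["text"]

print(before)  # 09:00 Welcome
print(after)   # 09:30 Welcome
```

Because read_agenda opens the file each time instead of once at startup, the second read picks up the new session time.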

When to add a tool, a resource, or a prompt

The right choice depends on what you're adding to your MCP server. Here are four rules of thumb, each with an example from the room booking MCP server:

  1. Add a tool for an action.
    • Why: A resource is read-only and a prompt is just a message, so neither can change anything.
    • Example: booking a room.
  2. Add a tool for data that Claude looks up during a task.
    • Why: Claude can call a tool whenever the task needs fresh data, but an attached resource shows the data as it was when the message was sent.
    • Example: the available rooms. Rooms get booked all day, so Claude checks which are available while booking one. That makes find_available_rooms a tool, even though it only reads data.
  3. Add a resource for data that a person should be able to attach.
    • Why: When a person already knows which data Claude needs, picking it from a menu is quicker than describing it or pasting it in. In Claude Code, Claude can also find and read the resource itself.
    • Example: the spring workshop agenda.
  4. Add a prompt for a message that people send often.
    • Why: People pick the saved message instead of retyping it, so nobody leaves out a detail.
    • Example: a team's weekly message, "Book a room for our team meeting next Monday at 10 a.m." Claude then calls find_available_rooms and book_room.
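
Rule 2 is the easiest one to get wrong, because both a tool and a resource can read data. This minimal sketch shows the difference in timing. The room names and the in-memory set are assumptions, and the time parameter is left out to keep it short.

```python
# Assumption: hypothetical rooms, all free when the message is sent.
available = {"Cedar", "Maple"}


def find_available_rooms():
    """Return a new sorted list of the rooms that are free right now."""
    return sorted(available)


# As an attached resource: read once, when the message is sent.
attached = find_available_rooms()

# Someone else books Cedar while Claude is working.
available.remove("Cedar")

# As a tool: called again at the moment Claude needs it.
live = find_available_rooms()

print(attached)  # ['Cedar', 'Maple']
print(live)      # ['Maple']
```

The attached copy still lists Cedar, so Claude could try to book a room that's already taken.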

If you're torn between a resource and a prompt, ask whether the text is the whole message. The weekly booking message is the whole message, so it's a prompt. The agenda goes along with a message that a staff member writes, so it's a resource.
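
One way to apply the rules of thumb is as a series of yes-or-no questions. This is a rough sketch, not a complete decision procedure. The choose function and its three flags are hypothetical names.

```python
def choose(is_action=False, claude_looks_it_up=False, is_whole_message=False):
    """Hypothetical helper: suggest a tool, a resource, or a prompt."""
    if is_action or claude_looks_it_up:
        return "tool"      # rules 1 and 2
    if is_whole_message:
        return "prompt"    # rule 4
    return "resource"      # rule 3: data that goes along with a message


print(choose(is_action=True))           # tool (booking a room)
print(choose(claude_looks_it_up=True))  # tool (the available rooms)
print(choose(is_whole_message=True))    # prompt (the weekly message)
print(choose())                         # resource (the agenda)
```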

Quick check

A team keeps a design document for each feature of its product. A developer who starts on a feature knows which document describes it and writes new instructions for Claude Code each time. How should the team's MCP server offer the design documents?

Which apps support resources and prompts

Not every app supports resources and prompts, so first check which apps will connect to your MCP server:

  • Claude Code and the Claude app support tools, resources, and prompts.
  • If an app you build with the Claude API connects through the MCP connector, a beta feature that handles the connection for you, it can currently use only tools.

So if your app uses the MCP connector, add a tool for any data Claude needs.

For example, suppose the company builds its own booking app with the MCP connector. The MCP connector supports only tools, so that app can't use the agenda resources. Instead, the developers add a tool that returns an agenda.
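
Here's a minimal sketch of such a tool. The definition and the result follow the MCP tool shapes. The tool name get_agenda, the event parameter, the event names, and the agenda text are assumptions.

```python
# Assumption: hypothetical events and agenda text.
AGENDAS = {
    "spring-workshop": "09:00 Welcome\n11:00 Planning",
    "fall-offsite": "10:00 Kickoff",
}

# The enum tells Claude which agendas exist, since no person picks from a menu.
GET_AGENDA_TOOL = {
    "name": "get_agenda",  # hypothetical tool name
    "description": "Return an event's agenda, with the time of every session.",
    "inputSchema": {
        "type": "object",
        "properties": {"event": {"type": "string", "enum": sorted(AGENDAS)}},
        "required": ["event"],
    },
}


def get_agenda(event):
    """Return the agenda as a tool result, or an error result for an unknown event."""
    found = event in AGENDAS
    text = AGENDAS[event] if found else f"No agenda found for {event}"
    return {"content": [{"type": "text", "text": text}], "isError": not found}


print(get_agenda("spring-workshop")["content"][0]["text"])
```

The developers can keep the agenda resources too and have both read from the same data, so staff in the Claude app can still attach an agenda.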

Quick check

A company's MCP server offers its product manuals as resources. The developers build an app with the Claude API to answer customers' questions, and the app reaches the MCP server only through the MCP connector. What should the developers add to the MCP server so that Claude can read the manuals?

Key takeaways

  • Add a tool for any action, and for data that Claude looks up during a task.
  • Add a resource for data that a person should be able to attach, so nobody has to describe it or paste it in.
  • Add a prompt for a message that people send often, so nobody has to retype it.
  • If Claude shouldn't read something, don't put it in a resource, because Claude can find and read resources itself in Claude Code.
  • If your app reaches your MCP server only through the MCP connector, offer the data Claude needs as a tool.