Choose between direct API calls, a CLI, and an MCP server

Lesson 1 · 8 min

A company has an internal API that staff use to book meeting rooms in the company's offices. The staff want to book rooms by asking Claude something like "Find a room for six people tomorrow at 2 p.m." How should Claude reach the room booking API?

Claude could reach the room booking API through direct API calls, a command-line tool (CLI), or an MCP server.

Only a hosted (remote) MCP server would work in all three places: chat, Claude Code, and apps the company builds. Direct API calls would work only within the one app that makes them, and a CLI would work mainly in Claude Code.

Three ways for Claude to reach your API

Here's how Claude would book a room through direct API calls, a CLI, or an MCP server:

  • Direct API calls would come from an app the company builds with the Claude API, such as a help page on the company intranet. The help page would offer Claude a book_room tool and book the room through the room booking API directly.
  • A CLI would let developers book rooms by typing a command in a terminal, such as rooms book --people 6 --at 14:00. Claude Code would run that same command on a developer's computer. If the CLI already exists, the company wouldn't need to build anything new.
  • An MCP server would give Claude a book_room tool and book the room through the room booking API. MCP (Model Context Protocol) is an open-source standard, so any app that supports MCP can use the same server.
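All three options end in the same booking call and differ only in how the request arrives. Here's a minimal sketch of that idea. The book_room function body, its fields, "Room A", and the run_* function names are hypothetical stand-ins for the company's real API. The message shapes follow Claude API tool use (tool_use and tool_result blocks) and MCP's tools/call request, but the sketch makes no network calls and isn't a complete app or server.

```python
import argparse
import json


def book_room(people: int, at: str) -> dict:
    """Hypothetical stand-in for a call to the room booking API."""
    return {"room": "Room A", "people": people, "at": at}


# Assumed inputs, matching the flags in the example CLI command.
SCHEMA = {
    "type": "object",
    "properties": {
        "people": {"type": "integer", "description": "Number of attendees"},
        "at": {"type": "string", "description": "Start time, HH:MM"},
    },
    "required": ["people", "at"],
}
DESCRIPTION = "Book a meeting room."

# 1. Direct API calls: the app sends this tool definition to the Claude API
#    and runs the tool itself when Claude returns a tool_use block.
CLAUDE_API_TOOL = {
    "name": "book_room",
    "description": DESCRIPTION,
    "input_schema": SCHEMA,
}


def run_tool_use(block: dict) -> dict:
    """Turn a tool_use block into the tool_result block sent back to Claude."""
    booking = book_room(**block["input"])
    return {
        "type": "tool_result",
        "tool_use_id": block["id"],
        "content": json.dumps(booking),
    }


# 2. CLI: parses the arguments of "rooms book --people 6 --at 14:00".
def run_cli(argv: list[str]) -> str:
    parser = argparse.ArgumentParser(prog="rooms")
    commands = parser.add_subparsers(dest="command", required=True)
    book = commands.add_parser("book")
    book.add_argument("--people", type=int, required=True)
    book.add_argument("--at", required=True)
    args = parser.parse_args(argv)
    return json.dumps(book_room(args.people, args.at))


# 3. MCP server: advertises the tool and answers JSON-RPC tools/call requests.
MCP_TOOL = {
    "name": "book_room",
    "description": DESCRIPTION,
    "inputSchema": SCHEMA,
}


def run_mcp_tool_call(request: dict) -> dict:
    """Answer one tools/call request, assumed to target book_room."""
    booking = book_room(**request["params"]["arguments"])
    content = [{"type": "text", "text": json.dumps(booking)}]
    return {"jsonrpc": "2.0", "id": request["id"], "result": {"content": content}}
```

The first wrapper lives inside one app and the second needs a terminal. Only the third speaks a protocol that other apps already understand.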

The company would host a remote MCP server on the internet so that chat on the web and on phones can reach it. Hosting would take a little more work up front than running the server locally. A local MCP server would run on one person's computer instead, where Claude Code or the Claude desktop app could use it but chat on the web or on a phone couldn't.
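A local server and a remote server can share the same logic and differ mainly in how messages travel. This simplified sketch serves one handler two ways: over standard input and output for a local server, and over HTTP for a remote one. The function names, the port, and the tool details are hypothetical. It answers only tools/list and skips MCP's initialization handshake, notifications, HTTPS, and sign-in, so a real server would normally use an MCP SDK instead.

```python
import json
import sys
from http.server import BaseHTTPRequestHandler, HTTPServer

# Hypothetical tool description; a real schema would list the inputs.
TOOL = {
    "name": "book_room",
    "description": "Book a meeting room.",
    "inputSchema": {"type": "object"},
}


def handle(request: dict) -> dict:
    """Answer one JSON-RPC request, whichever way it arrived."""
    reply = {"jsonrpc": "2.0", "id": request.get("id")}
    if request.get("method") == "tools/list":
        reply["result"] = {"tools": [TOOL]}
    else:
        # -32601 is the JSON-RPC code for "Method not found".
        reply["error"] = {"code": -32601, "message": "Method not found"}
    return reply


def serve_local(stdin=sys.stdin, stdout=sys.stdout) -> None:
    """Local: read one JSON message per line and write one reply per line."""
    for line in stdin:
        if line.strip():
            stdout.write(json.dumps(handle(json.loads(line))) + "\n")
            stdout.flush()


class RemoteHandler(BaseHTTPRequestHandler):
    """Remote: read one JSON message per HTTP POST and reply with JSON."""

    def do_POST(self) -> None:
        length = int(self.headers.get("Content-Length", 0))
        request = json.loads(self.rfile.read(length))
        body = json.dumps(handle(request)).encode()
        self.send_response(200)
        self.send_header("Content-Type", "application/json")
        self.send_header("Content-Length", str(len(body)))
        self.end_headers()
        self.wfile.write(body)


def serve_remote(port: int = 8000) -> None:
    # Assumption: a proxy in front of this process handles public HTTPS.
    HTTPServer(("127.0.0.1", port), RemoteHandler).serve_forever()
```

Only a program on the same computer can write to serve_local's input, which is why chat on the web or on a phone can't use it.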

Pick between direct API calls, a CLI, and an MCP server

To choose, find the row that matches the people who need your system:

| If the people who need your system use                                | Then use                     |
|-----------------------------------------------------------------------|------------------------------|
| Chat in the Claude app, on the web, desktop, or phone                 | A remote MCP server          |
| Claude Code, and your system has no CLI                               | A local or remote MCP server |
| Claude Code on their own computers, and your system already has a CLI | The CLI                      |
| Only one app that you build with the Claude API                       | Direct API calls             |
| More than one of these                                                | A remote MCP server          |

The company's staff ask Claude in chat on their computers and phones, so the company should build a remote MCP server.
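The table's rows can be sketched as a small function, which makes the order of the checks visible. The function name and the labels chat, claude_code, and one_app are hypothetical, and claude_code is assumed to mean Claude Code running on people's own computers.

```python
# Hypothetical labels for the places people use Claude.
KNOWN_USES = {"chat", "claude_code", "one_app"}


def choose(uses: set[str], has_cli: bool = False) -> str:
    """Return the option from the table row that matches these uses."""
    if not uses or not uses <= KNOWN_USES:
        raise ValueError(f"uses must be a non-empty subset of {KNOWN_USES}")
    # Chat, or more than one kind of use, points to a remote MCP server.
    if "chat" in uses or len(uses) > 1:
        return "A remote MCP server"
    if uses == {"claude_code"}:
        # Assumption: Claude Code runs on people's own computers.
        return "The CLI" if has_cli else "A local or remote MCP server"
    return "Direct API calls"


# The room booking company: staff ask Claude in chat.
print(choose({"chat"}))  # A remote MCP server
```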

Quick check

Support staff at an online store use Claude in chat on their phones. The staff want Claude to look up customer orders. The store's developers want Claude Code to look up the same orders, and they already have a CLI for the order system. What should the store build?

Checks for a remote MCP server or a CLI

If you choose a remote MCP server, check three things first:

  1. Chat in the Claude app connects to a remote MCP server from Anthropic's cloud, not from your own computer. So the server has to be reachable over the public internet, on the standard HTTPS port (443). A server on a private network, behind a VPN, or blocked by a firewall won't connect.
  2. A remote MCP server with no sign-in accepts requests from anyone who has its URL. Anyone with the room booking server's URL could book rooms. So add a sign-in before real users connect.
  3. On Claude's Team and Enterprise plans, an Owner of the organization adds a remote MCP server for everyone in it. In the Claude app, members can use the server only after an Owner adds it, so check with an Owner before you build.
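The first two checks can be sketched in code. The function names are hypothetical. url_problems catches obvious address mistakes, but it can't see firewalls or VPN rules, so also try the server from outside your network. is_signed_in compares one shared bearer token as a simplified stand-in for a real sign-in; MCP's authorization specification is based on OAuth.

```python
import hmac
import ipaddress
import socket
from urllib.parse import urlsplit


def resolve_host(host: str) -> list[str]:
    """Look up the IP addresses that a host name points to."""
    return [info[4][0] for info in socket.getaddrinfo(host, 443)]


def url_problems(url: str, resolve=resolve_host) -> list[str]:
    """Check 1 (partial): HTTPS, port 443, and only public IP addresses."""
    parts = urlsplit(url)
    if not parts.hostname:
        return ["no host name"]
    problems = []
    if parts.scheme != "https":
        problems.append("not HTTPS")
    # No explicit port means the scheme's default, which is 443 for HTTPS.
    if parts.port not in (None, 443):
        problems.append("not on port 443")
    addresses = resolve(parts.hostname)
    if not all(ipaddress.ip_address(a).is_global for a in addresses):
        problems.append("not a public address")
    return problems


def is_signed_in(headers: dict[str, str], expected_token: str) -> bool:
    """Check 2 (simplified): accept only requests carrying the shared token."""
    if not expected_token:
        return False  # A missing server-side token must not let everyone in.
    scheme, _, token = headers.get("Authorization", "").partition(" ")
    if scheme.lower() != "bearer":
        return False
    # compare_digest avoids leaking the token through comparison timing.
    return hmac.compare_digest(token.encode(), expected_token.encode())
```

The server would reject any request where is_signed_in returns False, so knowing the URL alone isn't enough to book a room.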

If you choose a CLI, check two things first:

  1. Claude can do anything the CLI's saved sign-in allows. If the room booking CLI is signed in as an admin who can cancel any booking, Claude can cancel any booking too. Because Claude Code can run commands on its own, sign the CLI in with an account that can do only what Claude needs.
  2. Claude Code can also work in a cloud session, which starts on a new virtual machine with a copy of your code. So a CLI set up on your own computer can be missing or signed out there.
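Both checks can be sketched as one script that runs at the start of a session. The function name and the permission names book and cancel_any are hypothetical. How you read the signed-in account's permissions depends on your CLI, so the sketch takes them as an argument, with None meaning signed out.

```python
import shutil
from typing import Optional

# Hypothetical: the only permission Claude needs for booking rooms.
NEEDED = {"book"}


def cli_problems(
    command: str,
    granted: Optional[set[str]],
    which=shutil.which,
) -> list[str]:
    """List reasons the CLI isn't ready, or isn't safe, for Claude to use."""
    # A new cloud session may not have the CLI installed at all.
    if which(command) is None:
        return [f"{command} is not installed"]
    # The CLI may be installed but have no saved sign-in.
    if granted is None:
        return [f"{command} is signed out"]
    problems = []
    if missing := sorted(NEEDED - granted):
        problems.append("missing permissions: " + ", ".join(missing))
    # Anything beyond NEEDED is something Claude could do but shouldn't.
    if extra := sorted(granted - NEEDED):
        problems.append("extra permissions: " + ", ".join(extra))
    return problems
```

An admin account with both book and cancel_any would be flagged for the extra permission, even though booking would work.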

Key takeaways

  • A remote MCP server lets Claude use your system in chat, in Claude Code, and in apps you build with the Claude API.
  • An existing CLI fits when people use only Claude Code on their own computers, and direct API calls fit when only one app needs your system.
  • Chat connects to a remote MCP server from Anthropic's cloud, so the server must be reachable over the public internet.
  • Require a sign-in on your MCP server, and sign your CLI in with an account that can do only what Claude needs.