Before you host your MCP server at a public URL, decide who can use it. Sign-in, formally called authentication, keeps outsiders from calling your tools. Some kinds of sign-in also tell your tools which person is using Claude.
For example, a company has an MCP server that lets staff book meeting rooms by asking Claude. The company's developers are about to host it at a public URL. Staff already sign in to the Claude app, but that doesn't protect the MCP server. Anyone who finds the URL can call the MCP server's tools from a script, without going through Claude.
The developers could block outsiders by creating an API key for the MCP server. But the Claude app stores one API key for the whole company, so the MCP server couldn't tell who made each booking.
Instead, the developers choose OAuth, a standard that lets each person sign in with their own account. The company enters the MCP server's URL in the Claude app's organization settings, under Connectors. A staff member then finds the MCP server in their own list of connectors and clicks Connect, which opens the company's usual sign-in page. Once the staff member signs in, Claude can book rooms in that person's name.
Choose an API key when you only need to block outsiders, or OAuth when you also need to know who each user is.
How the three sign-in options work
Claude supports three options: an API key, OAuth, and no sign-in. With no sign-in, your MCP server runs its tools for anyone who has its URL. Choose no sign-in only if all your tools are safe for anyone on the internet to use.
With an API key or OAuth, Claude sends a secret with every request to your MCP server:
- An API key is a long password for your MCP server. You generate it once, for example with Python's `secrets.token_urlsafe()` function, and store it where your MCP server can read it. Whoever sets up your MCP server in the Claude app or Claude Code enters that API key. On Team and Enterprise plans, an Owner enters one API key in the Claude app for all members to share. So don't rely on an API key to identify a person.
- An OAuth access token is a temporary secret that identifies one person. Claude gets the access token after the person signs in through your identity provider, the service that manages your users' accounts.
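Here's a minimal sketch of generating an API key once and reading it back later. It assumes you store the key in an environment variable. The variable name `MCP_API_KEY` and both function names are hypothetical.

```python
import os
import secrets


def generate_api_key() -> str:
    """Return a new random API key. Run this once, not on every server start."""
    # 32 random bytes, encoded as 43 characters of URL-safe text.
    return secrets.token_urlsafe(32)


def load_api_key() -> str:
    """Read the stored API key when the MCP server starts."""
    # Assumption: MCP_API_KEY is a hypothetical environment variable name.
    key = os.environ.get("MCP_API_KEY")
    if not key:
        # Stop here, so the server never runs without a key to check against.
        raise RuntimeError("MCP_API_KEY is not set")
    return key


if __name__ == "__main__":
    print(generate_api_key())
```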
Claude sends the secret but doesn't check it. Your MCP server must check it on every request and must refuse any request that fails the check:
- With an API key, your code reads the key from a request header and compares that key with the copy you stored.
- With OAuth, your code checks that your identity provider issued the access token for your MCP server. The MCP Python SDK's authorization guide shows where to put that check.
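The API key check could look like this sketch. The header name `X-API-Key` and the function name are assumptions, so use whichever header Claude is set up to send.

```python
import secrets
from collections.abc import Mapping


def has_valid_api_key(headers: Mapping[str, str], stored_key: str) -> bool:
    """Return True only if the request carries the stored API key."""
    # HTTP header names are case-insensitive, so compare them in lowercase.
    normalized = {name.lower(): value for name, value in headers.items()}
    # Assumption: the key arrives in a hypothetical X-API-Key header.
    sent_key = normalized.get("x-api-key", "")
    if not sent_key or not stored_key:
        return False
    # compare_digest is designed to resist timing attacks, unlike ==.
    return secrets.compare_digest(sent_key.encode(), stored_key.encode())
```

Run a check like this before any tool code, and refuse the request when it returns `False`.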
With OAuth, your code also decides what each person is allowed to see or change. Many identity providers let anyone sign up, so a staff-only MCP server that uses OAuth must check that each person belongs to a staff group.
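This sketch separates the two OAuth checks: whether the access token is valid for your MCP server, and whether the person is on staff. It assumes the access token is a JWT whose signature a library has already verified, so only its claims are left to check. The URLs, the `groups` claim, and the function and exception names are hypothetical, and your identity provider may report group membership differently.

```python
import time
from typing import Optional

# Assumption: all three values are hypothetical placeholders.
ISSUER = "https://login.example.com"
AUDIENCE = "https://mcp.example.com"
STAFF_GROUP = "staff"


class InvalidToken(Exception):
    """The access token isn't valid for this MCP server."""


class NotAllowed(Exception):
    """The access token is valid, but this person may not use the tool."""


def authorize_staff(claims: dict, now: Optional[float] = None) -> str:
    """Return the person's ID. Assumes the signature was already verified."""
    now = time.time() if now is None else now

    if claims.get("iss") != ISSUER:
        raise InvalidToken("issued by a different identity provider")

    # In a JWT, the audience can be one string or a list of strings.
    audience = claims.get("aud", [])
    if isinstance(audience, str):
        audience = [audience]
    if AUDIENCE not in audience:
        raise InvalidToken("issued for a different server")

    # A missing expiry time counts as expired.
    if claims.get("exp", 0) <= now:
        raise InvalidToken("expired")

    # Assumption: the provider lists group names in a "groups" claim.
    if STAFF_GROUP not in claims.get("groups", []):
        raise NotAllowed("not in the staff group")

    return claims["sub"]
```

Two exception types let your server answer differently: signing in again can fix an invalid access token, but it doesn't make an outsider a staff member.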
Choose a sign-in option
To choose a sign-in option, answer two questions about your tools:
- Are all your tools safe for anyone on the internet to use? A tool is safe if it reads only public data, changes nothing, and costs you little to run. If all your tools are safe, you can skip sign-in, just as a public website does.
- If not, does any tool need to know who each user is? Choose OAuth if any tool needs to record who did something, show a person's own data, or be limited to some members of an organization. Otherwise, choose an API key, which takes less setup.
Here are the answers for three MCP servers:
| What does the MCP server do? | Safe for anyone? | Needs to know who each user is? | Which option? |
|---|---|---|---|
| Searches public help pages | Yes | No | No sign-in |
| Searches the staff handbook | No | No | API key |
| Books meeting rooms for staff | No | Yes | OAuth |
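The two questions can be sketched as a small function, applied here to the three MCP servers in the table. The function and parameter names are hypothetical.

```python
def choose_sign_in(all_tools_safe: bool, needs_identity: bool) -> str:
    """Hypothetical helper that applies the two questions in order."""
    # Question 1: are all tools safe for anyone on the internet to use?
    if all_tools_safe:
        return "No sign-in"
    # Question 2: does any tool need to know who each user is?
    return "OAuth" if needs_identity else "API key"


print(choose_sign_in(all_tools_safe=True, needs_identity=False))   # No sign-in
print(choose_sign_in(all_tools_safe=False, needs_identity=False))  # API key
print(choose_sign_in(all_tools_safe=False, needs_identity=True))   # OAuth
```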
In the room booking example, the company's developers could use an API key and have Claude send each staff member's name as a tool input. But then anyone on staff could ask Claude to book a room in a coworker's name. With OAuth, the access token tells the MCP server who the staff member is.
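A minimal sketch of that difference, assuming the access token has already been checked and its `sub` claim holds the staff member's ID. The `book_room` function and its fields are hypothetical.

```python
def book_room(verified_claims: dict, tool_input: dict) -> dict:
    """Hypothetical tool that records a booking for the signed-in person."""
    return {
        "room": tool_input["room"],
        # Assumption: "sub" holds the staff member's ID. It comes from the
        # checked access token, never from the tool input.
        "booked_by": verified_claims["sub"],
    }


# The tool input names a coworker, but the booking goes to the signed-in person.
booking = book_room({"sub": "user-1"}, {"room": "A", "booked_by": "user-2"})
print(booking["booked_by"])  # user-1
```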
If you choose OAuth, plan for two things:
- An identity provider that works with Claude. Check yours against the requirements in Claude's authentication guide before you start building. Ideally, your identity provider supports Client ID Metadata Documents (CIMD), the recommended way to recognize apps like Claude. Dynamic Client Registration is an older way that still works with Claude but is deprecated in the MCP specification.
- A separate secret for any other API that your tools call. The access token that Claude sends is only for your MCP server, and the MCP specification forbids passing it on to another API. So when the room booking tools call the company's booking system, the MCP server uses its own API key for that system.
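The call to the booking system might be built like this sketch. The URL, the JSON fields, the bearer header, and the `BOOKING_API_KEY` environment variable are all assumptions about a hypothetical booking system.

```python
import json
import os
import urllib.request


def build_booking_request(user_id: str, room: str) -> urllib.request.Request:
    """Build, but don't send, a request to the company's booking system."""
    # Assumption: the MCP server's own key is stored in BOOKING_API_KEY.
    booking_key = os.environ["BOOKING_API_KEY"]
    # Assumption: hypothetical URL, JSON fields, and authorization scheme.
    body = json.dumps({"room": room, "booked_by": user_id}).encode()
    return urllib.request.Request(
        "https://booking.example.com/reservations",
        data=body,
        headers={
            "Authorization": f"Bearer {booking_key}",
            "Content-Type": "application/json",
        },
        method="POST",
    )
```

The function takes the person's ID rather than their access token, so it has no token to pass on by mistake.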
A company's MCP server lets Claude publish posts to the company blog. Only the marketing team should publish posts. The whole company uses the Claude app on a Team plan. Which option should the company's developers choose?
Ask for sign-in only when a tool needs it
Your MCP server can let people use its safe tools without signing in. When someone uses a tool that needs sign-in, Claude asks them to sign in first. Many websites work the same way: anyone can browse them, but you sign in to see your account. This setup works only with OAuth.
For example, an online store's MCP server has two tools: one searches products, and the other lists a customer's orders. Here's what happens when a customer uses them:
- The customer asks Claude about a product. Claude searches products and answers, with no sign-in.
- The customer asks about an order. Claude calls the tool that lists orders, which needs sign-in.
- The request has no access token, so the store's MCP server refuses it with a `401` error.
- The Claude app shows a Connect button in the chat, and the customer signs in to the store.
- Claude calls the tool again, this time with an access token.
Claude's documentation calls this setup lazy authentication. In the Claude app, its setting is Sign in when needed. Lazy authentication takes extra code, so choose it only if some of your users may not have an account yet.
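Here's a rough sketch of that extra code for the online store: a check that runs before each tool call and picks the HTTP status. The tool names, the URL, and both functions are hypothetical, and `verify_token` is a stand-in for a real access token check. The `WWW-Authenticate` header points the client to your OAuth metadata. Check Claude's documentation for the exact response it expects.

```python
from typing import Optional

# Assumption: hypothetical tool name and metadata URL.
PUBLIC_TOOLS = {"search_products"}
METADATA_URL = "https://store.example.com/.well-known/oauth-protected-resource"


def verify_token(token: str) -> Optional[str]:
    """Stand-in only. A real server validates the token and returns the user ID."""
    return {"demo-token": "customer-1"}.get(token)


def check_tool_call(tool_name: str, authorization: str = "") -> tuple[int, dict]:
    """Return the HTTP status and extra response headers for one tool call."""
    if tool_name in PUBLIC_TOOLS:
        return 200, {}
    # Expect an Authorization header value of the form "Bearer <token>".
    scheme, _, token = authorization.partition(" ")
    if scheme.lower() == "bearer" and verify_token(token) is not None:
        return 200, {}
    # Missing or invalid token: refuse, and say where sign-in details are.
    challenge = f'Bearer resource_metadata="{METADATA_URL}"'
    return 401, {"WWW-Authenticate": challenge}


print(check_tool_call("search_products")[0])                   # 200
print(check_tool_call("list_orders")[0])                       # 401
print(check_tool_call("list_orders", "Bearer demo-token")[0])  # 200
```

The sketch lists the public tools rather than the protected ones, so any tool you add later requires sign-in by default.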
In the room booking example, the company's developers require sign-in for every tool, because even the list of available rooms is for staff only.
A public library's MCP server has three tools. The `search_catalog` tool finds books, `list_borrowed_books` shows what a member has checked out, and `reserve_book` sets a book aside for a member. Which tools can safely work without sign-in?
Key takeaways
- Skip sign-in only for tools that are safe for anyone to use.
- Choose an API key to block outsiders, or OAuth when you also need to know who each user is.
- Make your MCP server check every API key or access token.
- Never pass a person's access token on to another API.