Claude Academy
Quiz 1 of 1 · Build an MCP server
Course quiz
Quiz · 15 min
What an MCP server is for, and a first example
    Choose between direct API calls, a CLI, and an MCP server
    Build MCP tools around the tasks people ask Claude to do
    Test MCP tools with the MCP Inspector
    Add an MCP server to Claude Code
Write tool descriptions and error messages
    Write descriptions for your MCP tools
    Write error messages for your MCP tools
Choose what to expose
    Choose between MCP tools, resources, and prompts
    Add a resource to your MCP server
    Add a prompt to your MCP server
Serve it to other people
    Give your MCP server a URL
    Choose a sign-in option for your MCP server
    Pass data from one MCP tool to another
    Keep long-running MCP tools from timing out
Quiz
    Course quiz
Completion badge