When Claude calls several of your MCP server's tools in a row, one tool often needs something that another tool made. Older versions of MCP put a series of tool calls into one group, called an MCP session. But the current version has no MCP sessions, so your MCP server needs another way to tell which tool calls belong together.
A coat check solves the same problem. You hand over your coat and get a ticket. Later, you hand back the ticket, and the attendant finds your coat.
For example, a company has an MCP server that lets staff book meeting rooms by asking Claude. Some events need several rooms, such as a team offsite with a main room and two breakout rooms. Staff often add the rooms one at a time, over several days. The create_event tool starts planning an event. The add_room tool books a room for an event.
Here's what happens when a staff member named Ana plans a team offsite:
- Ana asks Claude to start planning the offsite, and Claude calls create_event.
- The MCP server saves the new event and gives Claude an ID for the event.
- Ana asks Claude to add room 3 for Monday at 10 a.m.
- Claude calls add_room and hands back the ID. The MCP server finds Ana's offsite and books room 3 for the offsite.
The MCP specification calls this ID a handle.
You change your code in two places. In the tool that creates a new record, such as an event, return a handle. In each tool that reads or changes the record, add the handle as an input.
What goes wrong without a handle
With OAuth sign-in, your MCP server knows which person is using Claude. But OAuth doesn't tell the MCP server which event the person means. If Ana is planning two events, her request to add a room could be for either event.
So without a handle, the MCP server has to guess. Suppose the MCP server picks the person's most recent event by default. Here's how that default goes wrong:
- Ana starts planning a team offsite.
- Ana starts planning a client workshop.
- Ana asks Claude to add room 3 to the offsite. The most recent event is the workshop, so the MCP server adds room 3 to the workshop.
Ana wanted room 3 for the offsite, but the room went to the workshop.
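
Here's a minimal sketch of that mistake in plain Python. The events_by_user store and the user parameter are hypothetical, and the MCP setup is left out so the sketch runs by itself.

```python
# Hypothetical in-memory store: each person's events, oldest first.
events_by_user = {}


def create_event(user: str, name: str) -> None:
    """Save a new event, but return no handle."""
    events_by_user.setdefault(user, []).append({"name": name, "rooms": []})


def add_room(user: str, room_id: int) -> str:
    """Guess the event by picking the one this person created last."""
    event = events_by_user[user][-1]
    event["rooms"].append(room_id)
    return f"Booked room {room_id} for {event['name']}."


create_event("ana", "Team offsite")
create_event("ana", "Client workshop")

# Ana means the offsite, but add_room has no input that could say so.
result = add_room("ana", 3)
print(result)  # Booked room 3 for Client workshop.
```

The call raises no error, so the MCP server can't tell that the booking went to the wrong event.
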
Looking up the event by name can fail too, because two events can have the same name.
A handle fixes both problems. Each event gets its own handle, and the handle never changes. Claude knows from the chat which event Ana means, so Claude sends the handle for that event.
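
This sketch compares a lookup by name with a lookup by handle, assuming two events share the same name. The find_by_name helper and the in-memory events store are hypothetical.

```python
import uuid

events = {}  # hypothetical store: handle -> event


def create_event(name: str) -> str:
    """Save a new event and return its handle."""
    event_id = str(uuid.uuid4())
    events[event_id] = {"name": name, "rooms": []}
    return event_id


def find_by_name(name: str) -> list:
    """Hypothetical helper: return the handle of every event with this name."""
    return [event_id for event_id, event in events.items() if event["name"] == name]


first_id = create_event("Team offsite")
second_id = create_event("Team offsite")

# The name matches both events, so it can't pick one.
print(len(find_by_name("Team offsite")))  # 2

# The handle matches exactly one event.
events[first_id]["rooms"].append(3)
print(events[first_id]["rooms"], events[second_id]["rooms"])  # [3] []
```
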
A print shop's MCP server lets customers put together photo print orders by asking Claude, then check out themselves. The start_order tool begins an order, and the add_photo tool adds a photo to an order. A customer can have several unfinished orders. What should add_photo use to find the right order?
Add handles to your MCP server's tools
To add a handle, make two changes. In the room booking MCP server, the handle is named event_id:
- In create_event, generate a unique event_id. Save the new event under that ID, and return the ID to Claude.
- Give add_room an event_id input. When Claude calls add_room, use the event_id to find the event.
Here's the simplest version of the two tools:

    import uuid

    events = {}  # event_id -> event, kept in memory

    @mcp.tool()
    def create_event(name: str) -> dict:
        """Start planning an event. Returns an event_id."""
        event_id = str(uuid.uuid4())  # make the handle
        events[event_id] = {"name": name, "rooms": []}
        return {"event_id": event_id}  # give the handle to Claude

    @mcp.tool()
    def add_room(event_id: str, room_id: int) -> str:
        """Book a room for an event. Needs the event_id from create_event."""
        events[event_id]["rooms"].append(room_id)  # find the event by its handle
        return f"Booked room {room_id}."

The text in triple quotes is each tool's description. The two descriptions tell Claude which tool returns the event_id and which tool takes the event_id as an input.
When Ana starts planning the offsite, create_event returns a result like this one:
{"event_id": "7106843b-7d69-4e36-a6c6-1a29a8ff2e0b"}This result stays in Claude's conversation with Ana. When Ana adds a room to the offsite, Claude reads the event_id from the conversation and sends the event_id to add_room.
If Ana starts a new conversation, Claude doesn't have the event_id. The offsite is still saved on your MCP server, though. So add a tool that lists the signed-in person's events and their IDs. Then Claude can find the offsite's event_id in the new conversation.
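
Here's a minimal sketch of such a tool. The list_events name, the owner field, the short sample IDs, and the get_current_user helper are all hypothetical. The @mcp.tool() decorator is left out so the sketch runs by itself.

```python
# Hypothetical saved events. Each one records who created it.
events = {
    "id-1": {"name": "Team offsite", "owner": "ana", "rooms": [3]},
    "id-2": {"name": "Client workshop", "owner": "ana", "rooms": []},
    "id-3": {"name": "Sales kickoff", "owner": "ben", "rooms": []},
}


def get_current_user() -> str:
    """Hypothetical stand-in for looking up the signed-in person."""
    return "ana"


def list_events() -> list:
    """List the signed-in person's events and the event_id of each one."""
    user = get_current_user()
    return [
        {"event_id": event_id, "name": event["name"]}
        for event_id, event in events.items()
        if event["owner"] == user  # skip other people's events
    ]


for item in list_events():
    print(item["event_id"], item["name"])
# id-1 Team offsite
# id-2 Client workshop
```

The tool takes no user input on purpose. The person's identity comes from the sign-in, so Claude can't ask for someone else's events.
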
Rules for handles on a real MCP server
When you host a real MCP server that uses handles, follow three rules:
- Save what your tools create in a shared database. Anything your MCP server keeps in memory is lost when the server restarts. And if you run several copies of your MCP server to serve more people, the next tool call might go to a different copy. So keep everything in one database that all copies share.
- If handles expire, tell Claude when. If your MCP server deletes unfinished records after a set time, put the time limit in the description of the tool that returns the handle, so Claude can tell people how long they have. If Claude sends a handle that has expired or matches nothing, reply with an error message that says what to do next.
- Check who may use each handle.
  - If people sign in to your MCP server with their own accounts, save who may use each handle. That might be only the creator, or everyone on a team. Then refuse any request from a person who isn't on that list. To find out which person sent a request, use the subject field of the OAuth access token that comes with the request. Until you set that field, subject is None for everyone. "Add a resource to your MCP server" explains how to set and read the field.
  - If people don't have their own accounts, anyone who has a handle can use it. Generate handles that are hard to guess, as uuid.uuid4() does, and set a time limit.
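
The three rules can be sketched together. This sketch assumes that only the creator may use a handle, that handles expire after 7 days, and that a SQLite file stands in for the shared database. The table layout is hypothetical. The subject is a plain argument here, but a real tool would read it from the access token instead of accepting it from Claude.

```python
import os
import sqlite3
import tempfile
import time
import uuid
from contextlib import closing

# Assumptions: a temporary SQLite file and a 7-day time limit.
DB_PATH = os.path.join(tempfile.mkdtemp(), "events.db")
TTL_SECONDS = 7 * 24 * 60 * 60


def connect():
    """Open a new connection, so no event data lives in this process."""
    return closing(sqlite3.connect(DB_PATH))


# Hypothetical tables. NOT NULL rejects an event whose subject is None.
with connect() as db, db:
    db.execute(
        "CREATE TABLE events (event_id TEXT PRIMARY KEY, owner TEXT NOT NULL,"
        " name TEXT NOT NULL, expires_at REAL NOT NULL)"
    )
    db.execute("CREATE TABLE rooms (event_id TEXT NOT NULL, room_id INTEGER NOT NULL)")


def create_event(subject: str, name: str) -> dict:
    """Start planning an event. Returns an event_id that expires after 7 days."""
    event_id = str(uuid.uuid4())
    with connect() as db, db:  # the second "db" commits on success
        db.execute(
            "INSERT INTO events VALUES (?, ?, ?, ?)",
            (event_id, subject, name, time.time() + TTL_SECONDS),
        )
    return {"event_id": event_id}


def add_room(subject: str, event_id: str, room_id: int) -> str:
    """Book a room for an event. Needs the event_id from create_event."""
    with connect() as db, db:
        row = db.execute(
            "SELECT owner, expires_at FROM events WHERE event_id = ?", (event_id,)
        ).fetchone()
        # A missing event and someone else's event get the same reply.
        if row is None or row[0] != subject:
            raise ValueError(
                "None of your events match this event_id. "
                "Check the event_id, or call create_event to start a new event."
            )
        if row[1] < time.time():
            raise ValueError(
                "This event_id expired after 7 days. "
                "Call create_event to start a new event."
            )
        db.execute("INSERT INTO rooms VALUES (?, ?)", (event_id, room_id))
    return f"Booked room {room_id}."


offsite_id = create_event("ana", "Team offsite")["event_id"]
print(add_room("ana", offsite_id, 3))  # Booked room 3.

try:
    add_room("ben", offsite_id, 4)  # Ben has the handle but didn't create the event
except ValueError as error:
    print(error)
```

Ben gets the same message as someone who sends a made-up handle, so the reply doesn't reveal that Ana's event exists. A SQLite file is shared only by copies that can reach the same file, so copies on separate machines need a database they can all reach over the network.
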
An online store's MCP server keeps each shopping cart in memory for 24 hours and returns a cart_id. The store runs three copies of the MCP server. Seconds after Claude creates a cart, the add_item tool sometimes reports that no cart matches the cart_id. What should the store's developers change?
Key takeaways
- Return a handle from each tool that creates a new record, such as a cart or an event.
- Add the handle as an input to each tool that reads or changes the record.
- Save what your tools create in a shared database when you host your MCP server.
- If handles expire, put the time limit in the tool's description.
- If people sign in, save who may use each handle and refuse requests from anyone else. If they don't, make handles hard to guess.