Keep long-running MCP tools from timing out

Lesson 13 · 10 min

When Claude calls an MCP tool, Claude Code waits for the tool to respond. If the tool takes too long to respond, the tool call times out, and Claude gets an error message instead of a result. You probably treat a large download the same way. If the progress bar keeps moving, you wait. If the bar stops for several minutes, you cancel.

To prevent a timeout, your MCP tool can send progress updates, formally called progress notifications. A progress update is a short message that says how far along the tool is.
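
To make that concrete, here's a minimal sketch of what one progress update looks like as a message, assuming the field names in the MCP specification (notifications/progress, progressToken, progress, total). The function progress_notification and the token "call-1" are hypothetical, made up for this example.

```python
import json

def progress_notification(token, progress, total=None):
    """Hypothetical helper: build one JSON-RPC progress notification."""
    params = {"progressToken": token, "progress": progress}
    if total is not None:
        params["total"] = total  # optional: how much work there is in all
    # There's no "id" field because a notification doesn't expect a reply.
    return {"jsonrpc": "2.0", "method": "notifications/progress", "params": params}

# "call-1" is a made-up token. The message says 3 of 10 steps are done.
message = progress_notification("call-1", 3, total=10)
print(json.dumps(message, indent=2))
```

The token comes from the client's request and ties the update to one tool call. You don't normally build this message by hand, because an SDK can build and send it for you.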

For example, a company has an MCP server that lets staff book meeting rooms by asking Claude. The company has 12 rooms, and a tablet by each door shows the day's bookings.

The company's developers wrote the software that runs on the tablets. Each time they improve the software, they need to install the new version on all 12 tablets. To let Claude Code handle these installations, the developers added a tool named install_on_tablets to the MCP server. The tool works on one tablet at a time, and each installation takes about a minute.

The whole job takes about 12 minutes, but Claude Code waits only five minutes for this tool to respond. Without progress updates, Claude Code ends the tool call before the tool can finish.

With progress updates, the tool sends Claude Code a short message each time a tablet gets the new version. Every message starts the five-minute wait over. Since a message arrives about once a minute, Claude Code keeps waiting until all 12 tablets have the new version.

To keep a long-running MCP tool from timing out in Claude Code, make the tool send progress updates until its work is done.

How long Claude Code waits for a tool to respond

Claude Code has a built-in time limit for MCP tools, called the idle timeout. When Claude calls your tool, Claude Code starts a timer. Every time the tool sends a progress update, the timer goes back to zero. If the timer reaches the idle timeout before the tool finishes, Claude Code ends the tool call.

By default, the idle timeout depends on how Claude Code connects to your MCP server:

  • At a URL, over HTTP: five minutes.
  • On your own computer, over stdio: 30 minutes.

The idle timeout doesn't limit how long your tool can run in total. It limits only how long your tool can go without sending a progress update or a result. In the room booking example, Claude Code connects at a URL, so the limit is five minutes. Even so, install_on_tablets can run for 12 minutes because the tool sends a progress update about once a minute.
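
You can see the timer's behavior in a toy model. This is a minimal sketch, not Claude Code's actual code: replay_call is a hypothetical function, and it assumes the call ends as soon as the silence reaches the idle timeout.

```python
# Default idle timeouts from this lesson, in minutes.
IDLE_TIMEOUT = {"http": 5, "stdio": 30}

def replay_call(update_times, finish_time, transport):
    """Hypothetical model of the timer. Times are minutes since the call started."""
    limit = IDLE_TIMEOUT[transport]
    last_heard = 0  # the timer starts when Claude calls the tool
    for t in [*update_times, finish_time]:
        if t - last_heard >= limit:  # assumption: reaching the limit ends the call
            return ("timed out", last_heard + limit)
        last_heard = t  # each message sets the timer back to zero
    return ("finished", finish_time)

print(replay_call([], 12, "http"))            # ('timed out', 5)
print(replay_call(range(1, 13), 12, "http"))  # ('finished', 12)
print(replay_call([], 12, "stdio"))           # ('finished', 12)
```

The last line shows an easy trap: a silent 12-minute tool can pass over stdio and still time out once Claude Code connects at a URL.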

If a tool does reach the idle timeout, Claude gets an error message like this one, where 300s means 300 seconds (five minutes):

```plaintext
MCP server "rooms" tool "install_on_tablets" sent no response or progress for 300s; aborting.
```

Add progress updates to your tool's code

To send progress updates with the MCP Python SDK, make three changes to your tool's code:

  1. Define the function with async def instead of def. Sending a progress update requires await, which works only inside an async function. This change lets your tool send progress updates while the function is still running.
  2. Import Context, then add the parameter ctx: Context. This parameter gives your tool a way to send progress updates. You can change the name ctx, but the type must be Context. The SDK fills in the value, so Claude doesn't have to.
  3. Call await ctx.report_progress(...) whenever your tool finishes part of its work. In the parentheses, put a number that shows how much work is done so far. For example, a tool that copies files could send 1 after the first file, 2 after the second file, and so on. An integer or a decimal works, as long as the number goes up every time.

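Here's install_on_tablets with all three changes. The server setup line is an assumption about your project, and install is a hypothetical placeholder for your own installation code:

```python
import asyncio

from mcp.server.mcpserver import Context, MCPServer

mcp = MCPServer("rooms")  # assumption: reuse your existing server object if you have one

async def install(version: str, tablet: int) -> None:
    await asyncio.sleep(60)  # hypothetical placeholder for a real installation

@mcp.tool()
async def install_on_tablets(version: str, ctx: Context) -> str:
    """Install a software version on all 12 tablets."""
    for tablet in range(1, 13):  # tablets 1 to 12
        await install(version, tablet)  # takes about a minute
        await ctx.report_progress(tablet)  # send a progress update
    return "All 12 tablets have the new version."
```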

The install_on_tablets tool installs the new version on one tablet, sends a progress update, and then moves on to the next tablet. Each progress update says how many tablets have the new version so far.
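
You can check the progress numbers without running a server or waiting 12 minutes. This is a minimal sketch, assuming the tool uses ctx only to call report_progress. RecordingContext is a hypothetical stand-in for the SDK's Context, and this install returns immediately.

```python
import asyncio

class RecordingContext:
    """Hypothetical stand-in for Context that saves updates instead of sending them."""

    def __init__(self):
        self.updates = []

    async def report_progress(self, progress):
        self.updates.append(progress)

async def install(version, tablet):
    await asyncio.sleep(0)  # hypothetical instant installation, for testing

async def install_on_tablets(version, ctx):
    for tablet in range(1, 13):  # tablets 1 to 12
        await install(version, tablet)
        await ctx.report_progress(tablet)
    return "All 12 tablets have the new version."

ctx = RecordingContext()
result = asyncio.run(install_on_tablets("2.0", ctx))  # "2.0" is a made-up version

# Compare each update with the next one: the number must go up every time.
always_rising = all(a < b for a, b in zip(ctx.updates, ctx.updates[1:]))
print(len(ctx.updates), always_rising)  # 12 True
```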

Choose how often to send progress updates

Send progress updates well under five minutes apart. Five minutes is the shorter of Claude Code's two default idle timeouts, so updates at that pace keep your tool within the default limit over both HTTP and stdio.

You can send a progress update each time your tool finishes part of its work, such as installing the new version on one tablet.

If one part of the work takes several minutes, send progress updates while your tool waits. For example, suppose all 12 tablets get the new version in a single 12-minute installation. Here's how install_on_tablets could send a progress update every 30 seconds until the installation is finished. The functions start_install and install_finished stand for your own code:

```python
import asyncio

# Inside install_on_tablets (start_install and install_finished are your own helpers):
await start_install(version)  # start the installation
seconds = 0
while not await install_finished():  # check whether it's done
    await asyncio.sleep(30)  # wait 30 seconds
    seconds += 30  # the number goes up every time
    await ctx.report_progress(seconds)  # send a progress update
```
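
That loop needs a way to ask whether the work is done. If your work is one long await instead, a different technique can help: run the work as a background task and report progress while it runs. This is a minimal sketch, and await_with_progress, report, and install_all are hypothetical names.

```python
import asyncio

async def await_with_progress(work, report, interval=30):
    """Hypothetical helper: run one coroutine and report every `interval` seconds."""
    task = asyncio.create_task(work)
    elapsed = 0
    try:
        while True:
            # asyncio.wait leaves the task running when its timeout passes.
            done, _ = await asyncio.wait({task}, timeout=interval)
            if done:
                return task.result()  # raises the error if the work failed
            elapsed += interval
            await report(elapsed)
    finally:
        task.cancel()  # stops unfinished work; has no effect on a finished task

async def demo():
    updates = []

    async def report(value):  # stands in for ctx.report_progress
        updates.append(value)

    async def install_all(version):  # hypothetical single long installation
        await asyncio.sleep(0.2)  # shortened so the demo runs quickly
        return f"Version {version} installed."

    result = await await_with_progress(install_all("2.0"), report, interval=0.05)
    return result, updates

result, updates = asyncio.run(demo())
print(result)  # Version 2.0 installed.
```

In a real tool, you would pass ctx.report_progress as report. The work itself has to be async: a blocking call would stop the updates from going out.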

Also set a maximum time for your tool to wait. Otherwise, if the work never finishes, your tool keeps sending progress updates, the timer keeps resetting, and Claude Code could wait for hours.
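
Here's a minimal sketch of the polling loop with a maximum wait. The function wait_for_install is hypothetical, and the 20-minute default is an assumption that leaves some margin over a 12-minute installation.

```python
import asyncio
import time

async def wait_for_install(install_finished, report, interval=30, max_wait=20 * 60):
    """Hypothetical helper: poll until done or until max_wait seconds have passed."""
    deadline = time.monotonic() + max_wait  # assumed default: 20 minutes
    seconds = 0
    while not await install_finished():
        if time.monotonic() >= deadline:
            return "The installation didn't finish in time. Check the tablets."
        await asyncio.sleep(interval)
        seconds += interval
        await report(seconds)  # ctx.report_progress in a real tool
    return "All 12 tablets have the new version."

async def never_finished():  # simulates an installation that's stuck
    return False

async def ignore(value):  # discards progress updates in this demo
    pass

# Short times so the demo runs quickly.
reply = asyncio.run(wait_for_install(never_finished, ignore, interval=0.01, max_wait=0.05))
print(reply)  # The installation didn't finish in time. Check the tablets.
```

The sketch uses time.monotonic for the deadline because changes to the system clock don't affect it. It returns a message so that Claude can tell the user what went wrong.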

Quick check

A company's MCP server has a tool named back_up_databases, which backs up three databases, one at a time. Each backup takes 10 minutes. The company's developers connect Claude Code to the MCP server at a URL. How can they keep the tool from timing out?

Keep your tool from timing out in the Claude app

Claude Code and the Claude app limit your tool in different ways:

  • Claude Code limits the time between progress updates. Each progress update gives your tool more time.
  • The Claude app limits the total time of a tool call. For a remote MCP server, the limit is four minutes on the web and desktop, so progress updates aren't enough to keep a long tool call running.
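
The two limits can be sketched as two conditions. The symbols are assumptions for this example: $t_0 = 0$ is when the call starts, $t_1, \dots, t_n$ are the times of the progress updates, and $t_{n+1} = T$ is when the result arrives, all in minutes.

$$
\begin{aligned}
\text{Claude Code over HTTP:} \quad & \max_{1 \le i \le n+1} \left(t_i - t_{i-1}\right) < 5 \\
\text{Claude app:} \quad & T < 4
\end{aligned}
$$

For install_on_tablets, the longest gap is about 1 minute and $T$ is about 12 minutes. The tool meets the first condition and fails the second. Sending more updates shrinks the gaps but doesn't change $T$.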

To stay within the Claude app's limit, split long work into several tool calls:

  1. Stop before four minutes are up. Make your tool return a result, even if the work isn't finished.
  2. Tell Claude what's left. For example, install_on_tablets could return this result: "Three of 12 tablets have the new version. Call this tool again to continue."
  3. Skip finished work. When Claude calls your tool again, make the tool pick up where it stopped.
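
The three steps can be sketched as follows. The names install_batch, finished, and FakeTablets are hypothetical. The sketch assumes a 200-second budget per call, which leaves 40 seconds of margin under the four-minute limit, and about 60 seconds per tablet.

```python
import asyncio
import time

finished = {}  # hypothetical record: version -> set of tablets already updated

async def install_batch(version, install, budget=200, per_tablet=60, clock=time.monotonic):
    """Install on as many tablets as fit in `budget` seconds (assumed values)."""
    done = finished.setdefault(version, set())
    start = clock()
    for tablet in range(1, 13):
        if tablet in done:
            continue  # step 3: skip finished work
        if clock() - start + per_tablet > budget:  # step 1: stop before time runs out
            # Step 2: tell Claude what's left.
            return (f"{len(done)} of 12 tablets have the new version. "
                    "Call this tool again to continue.")
        await install(version, tablet)
        done.add(tablet)
    return "All 12 tablets have the new version."

class FakeTablets:
    """Hypothetical test helper: each installation moves a fake clock 60 seconds."""

    def __init__(self):
        self.now = 0

    def clock(self):
        return self.now

    async def install(self, version, tablet):
        self.now += 60

fake = FakeTablets()
replies = [asyncio.run(install_batch("2.0", fake.install, clock=fake.clock))
           for _ in range(4)]  # four separate tool calls
print(replies[0])  # 3 of 12 tablets have the new version. Call this tool again to continue.
print(replies[3])  # All 12 tablets have the new version.
```

Three tablets fit in each call, so the job takes four calls. The finished dictionary lives in memory and is lost if the server restarts, so a real tool would likely save it to a database or ask each tablet which version it has.
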

Quick check

A company's accountants use the Claude app on the web. When they ask Claude to email this month's invoices, Claude calls a tool named send_invoices. Sending every invoice takes about 10 minutes, so the tool times out. How can the company's developers fix the tool?

Key takeaways

  • Claude Code ends a tool call if the tool goes too long without sending a progress update or a result.
  • Each progress update resets Claude Code's timer, so a tool that keeps sending progress updates has time to finish.
  • To send a progress update from your tool, call the MCP Python SDK's report_progress method.
  • Send progress updates often enough that Claude Code's timer never gets close to the idle timeout.
  • The Claude app has its own time limit, so split long work into several shorter tool calls.