Write error messages for your MCP tools

Lesson 6 · 10 min

When one of your MCP tools fails, your MCP server sends Claude an error message. Claude can't see the code your tool runs, so that error message is Claude's only clue about what went wrong.

To see why that matters, pretend you're Claude. You're connected to a company's MCP server for booking meeting rooms. You have two tools, and both use the company's booking API:

  1. find_available_rooms lists each available room's name and ID number.
  2. book_room books a room by its ID.

A staff member tells you, "Book room 612 for 10 a.m. tomorrow." You call book_room with 612 as the room ID, and this error message comes back:

plaintext
Error executing tool book_room

What do you do next? Maybe 612 is the wrong ID. Maybe the room is already booked. Maybe the booking API is down. Each problem needs a different next step, and you can only guess which problem you have.

Suppose you got this error message instead:

plaintext
Error executing tool book_room: No room has the ID 612. Call find_available_rooms to look up the room's ID.

This time, you know what to do. You call find_available_rooms and learn that "Room 612" is only the name on the door. The room's ID is 17. You call book_room with 17, and the staff member gets the room.

In every error message, tell Claude what went wrong and what to do next.

Add error messages to your tool's code

In version 2 of the MCP Python SDK, each tool is a Python function, and you write the error messages inside that function. For each problem your tool can run into, add two things:

  1. A check that detects the problem, such as an if statement.
  2. A raise ToolError(...) line with your error message inside the parentheses. That line stops the function and sends the error message to Claude.

For example, book_room checks for a wrong room ID like this:

python
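from datetime import date
from typing import Any

from mcp.server.mcpserver.exceptions import ToolError

@mcp.tool()  # mcp is your server object, created elsewhere in the file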
async def book_room(room_id: int, day: date, hour: int) -> dict[str, Any]:
    response = ...  # send the booking to the booking API
    if response.status_code == 404:  # no room has this ID
        raise ToolError(
            f"No room has the ID {room_id}. "
            "Call find_available_rooms to look up the room's ID."
        )
    ...

Each sentence of the error message tells Claude one thing:

  • What went wrong: No room has the ID {room_id}.
  • What to do next: Call find_available_rooms to look up the room's ID.
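
To watch that message lead to a fix, you can run this minimal sketch without the SDK or a booking API. It assumes a stand-in ToolError class and a hypothetical ROOMS table in place of the API. The last few lines play Claude's part by following the next step in the message.

```python
from datetime import date, timedelta
from typing import Any


class ToolError(Exception):
    """Stand-in for the SDK's ToolError, so this sketch runs on its own."""


# Assumption: a hypothetical in-memory table replaces the booking API.
ROOMS = {17: "Room 612"}  # room ID -> name on the door


def find_available_rooms() -> list[dict[str, Any]]:
    return [{"id": room_id, "name": name} for room_id, name in ROOMS.items()]


def book_room(room_id: int, day: date, hour: int) -> dict[str, Any]:
    if room_id not in ROOMS:  # plays the role of the API's 404 response
        raise ToolError(
            f"No room has the ID {room_id}. "
            "Call find_available_rooms to look up the room's ID."
        )
    return {"room_id": room_id, "day": day.isoformat(), "hour": hour}


tomorrow = date.today() + timedelta(days=1)
try:
    booking = book_room(612, tomorrow, 10)  # 612 is the name, not the ID
except ToolError as error:
    print(error)
    # Follow the next step: look up the ID, then book again.
    rooms = find_available_rooms()
    room_id = next(room["id"] for room in rooms if room["name"] == "Room 612")
    booking = book_room(room_id, tomorrow, 10)

print(booking["room_id"])  # prints 17
```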

What happens without ToolError

Each result from your tool includes a field called isError, which is true when the tool failed. When a tool fails, the result needs two things:

  1. isError set to true. Otherwise, your error message looks like a successful answer.
  2. Your error message. Otherwise, Claude has to guess what went wrong.
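
Here is roughly what a failed result with both parts looks like, written as a Python dictionary. The content, type, and text field names are assumptions taken from the MCP specification's tool result format, and a real result may carry more fields. The SDK builds this result for you, so you don't write it by hand.

```python
import json

# Simplified sketch: content/type/text are assumed from the MCP specification.
failed_result = {
    "content": [
        {
            "type": "text",
            # The error message Claude reads.
            "text": (
                "Error executing tool book_room: No room has the ID 612. "
                "Call find_available_rooms to look up the room's ID."
            ),
        }
    ],
    "isError": True,  # marks the call as a failure
}

print(json.dumps(failed_result, indent=2))
```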

Raising a ToolError sets isError to true and sends your error message. You could instead return the error message, or raise an ordinary Python error (called an exception) such as ValueError. But each of those alternatives leaves something out:

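| Code in your tool       | Error message sent? | isError set to true? |
|-------------------------|---------------------|----------------------|
| raise ToolError("...")  | Yes                 | Yes                  |
| return {"error": "..."} | Yes                 | No                   |
| raise ValueError("...") | No                  | Yes                  |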
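
You can reproduce those three outcomes with a toy model of a server calling a tool. The run_tool function and the three small tools are hypothetical, and ToolError is a stand-in class. This is a sketch of the behavior described above, not the SDK's own code.

```python
import json
from typing import Any, Callable


class ToolError(Exception):
    """Stand-in for the SDK's ToolError."""


def run_tool(name: str, tool: Callable[[], Any]) -> tuple[bool, str]:
    """Hypothetical model of a server call. Returns (isError, text for Claude)."""
    prefix = f"Error executing tool {name}"
    try:
        return False, json.dumps(tool())  # any returned value counts as success
    except ToolError as error:
        return True, f"{prefix}: {error}"  # failure, with your message
    except Exception:
        return True, prefix  # failure, with no explanation


MESSAGE = "No room has the ID 612."


def raises_tool_error() -> None:
    raise ToolError(MESSAGE)


def returns_error() -> dict[str, str]:
    return {"error": MESSAGE}


def raises_value_error() -> None:
    raise ValueError(MESSAGE)


for tool in (raises_tool_error, returns_error, raises_value_error):
    is_error, text = run_tool("book_room", tool)
    print(is_error, text)
# True Error executing tool book_room: No room has the ID 612.
# False {"error": "No room has the ID 612."}
# True Error executing tool book_room
```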

Choose the next step to include in an error message

Anthropic's guide to writing tools recommends error messages that give Claude a specific next step. If you're not sure what Claude should do next, ask yourself who can fix the problem. Here are three common answers, each with an example from the room booking MCP server:

  1. Claude can fix the problem.
    • Example: The staff member wants a room at 2 p.m., and Claude passes 2 as the hour when book_room expects 14.
    • Error message: Rooms can't be booked at 2 a.m. Use a 24-hour clock, such as 14 for 2 p.m.
  2. The person using Claude has to decide.
    • Example: The staff member wants a room on a holiday, when the office is closed. Only the staff member knows which other day would work.
    • Error message: The office is closed on January 1. Ask the staff member to choose another day.
  3. Neither Claude nor the person can fix the problem.
    • Example: The booking API is down, so find_available_rooms fails no matter what Claude changes.
    • Error message: The booking API isn't responding. Tell the staff member to try again later.
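
The three cases above could map to three checks, as in this minimal sketch. The check_booking helper, the 8 a.m. opening hour, the HOLIDAYS set, and the api_is_up flag are all hypothetical, and ToolError is a stand-in class. The sketch covers only these three problems.

```python
from datetime import date


class ToolError(Exception):
    """Stand-in for the SDK's ToolError."""


OPENING_HOUR = 8  # assumption: the office opens at 8 a.m.
HOLIDAYS = {(1, 1)}  # assumption: (month, day) pairs when the office is closed


def check_booking(day: date, hour: int, api_is_up: bool) -> None:
    """Hypothetical helper: raise a ToolError aimed at whoever can act on it."""
    # 1. Claude can fix it: an early hour probably means a 12-hour clock mix-up.
    if 1 <= hour < OPENING_HOUR:
        raise ToolError(
            f"Rooms can't be booked at {hour} a.m. "
            f"Use a 24-hour clock, such as {hour + 12} for {hour} p.m."
        )
    # 2. The person has to decide: only they know which other day works.
    if (day.month, day.day) in HOLIDAYS:
        raise ToolError(
            f"The office is closed on {day:%B} {day.day}. "
            "Ask the staff member to choose another day."
        )
    # 3. Neither can fix it. api_is_up is a hypothetical flag for an outage.
    if not api_is_up:
        raise ToolError(
            "The booking API isn't responding. "
            "Tell the staff member to try again later."
        )


try:
    check_booking(date(2030, 3, 4), 2, api_is_up=True)
except ToolError as error:
    print(error)
# Rooms can't be booked at 2 a.m. Use a 24-hour clock, such as 14 for 2 p.m.
```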

Quick check

A store manager asks Claude for last quarter's sales, so Claude asks the store's sales report tool for all three months. But the tool can report on only one month at a time, and the call fails. If the error message starts with "The date range is too long," what should it say next?

Catch exceptions from your tool's API calls

An if statement can't detect every problem. When the booking API doesn't respond, your tool has no response to check. Instead, the library that calls the API raises its own exception. That exception isn't a ToolError, so Claude gets no explanation:

plaintext
Error executing tool find_available_rooms

To explain the failure, catch the exception (intercept it in your own code) and raise a ToolError instead:

python
# At the top of the file: import httpx2
# Inside find_available_rooms:
try:
    response = await api.get("/rooms")  # call the booking API
except httpx2.RequestError as exc:  # no response arrived
    raise ToolError(
        "The booking API isn't responding. "
        "Tell the staff member to try again later."
    ) from exc  # keep the original exception as the cause

In this code, api is the tool's connection to the booking API, and httpx2 is the library that provides the connection.
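
To try this pattern without a network, you can swap in a fake connection that always fails. In this minimal sketch, OfflineApi is hypothetical, and RequestError and ToolError are stand-ins for the httpx2 and SDK classes of the same names.

```python
import asyncio
from typing import Any


class ToolError(Exception):
    """Stand-in for the SDK's ToolError."""


class RequestError(Exception):
    """Stand-in for httpx2.RequestError."""


class OfflineApi:
    """Hypothetical connection to a booking API that never responds."""

    async def get(self, path: str) -> Any:
        raise RequestError(f"no response from {path}")


async def find_available_rooms(api: OfflineApi) -> Any:
    try:
        return await api.get("/rooms")
    except RequestError as exc:
        # Replace the library's exception with a message Claude can act on.
        raise ToolError(
            "The booking API isn't responding. "
            "Tell the staff member to try again later."
        ) from exc


try:
    asyncio.run(find_available_rooms(OfflineApi()))
except ToolError as error:
    print(error)  # the message meant for Claude
    print(error.__cause__)  # prints "no response from /rooms"
```

Writing raise ... from exc stores the original exception in __cause__, so the low-level detail stays available in tracebacks while the message itself stays short.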

You don't need to catch every possible exception. Catch the ones you expect, such as a lost connection or a timeout. The SDK writes any exception you don't catch to your MCP server's log so you can track down the cause.
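
Two expected exceptions can need different next steps when the tool changes data. This minimal sketch assumes that a refused connection means the booking was never sent, while a timeout means it may have gone through. Python's built-in ConnectionRefusedError and TimeoutError stand in for your HTTP library's own exception classes, ToolError is a stand-in class, and the send_booking parameter is hypothetical.

```python
from typing import Any, Callable


class ToolError(Exception):
    """Stand-in for the SDK's ToolError."""


def book_room(room_id: int, send_booking: Callable[[int], Any]) -> Any:
    """send_booking is a hypothetical function that calls the booking API."""
    try:
        return send_booking(room_id)
    except ConnectionRefusedError as exc:
        # Assumption: the request never reached the API, so nothing changed.
        raise ToolError(
            "The booking API isn't responding, so the room wasn't booked. "
            "Tell the staff member to try again later."
        ) from exc
    except TimeoutError as exc:
        # Assumption: the request was sent, so a retry could book twice.
        raise ToolError(
            "The booking API timed out, so the room might already be booked. "
            "Don't call book_room again. "
            "Ask the staff member to check whether the booking exists."
        ) from exc
    # Any other exception is unexpected and passes through uncaught.


def slow_api(room_id: int) -> Any:
    """Hypothetical API call that always times out."""
    raise TimeoutError


try:
    book_room(17, slow_api)
except ToolError as error:
    print(error)
```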

Key takeaways

  • In every error message, tell Claude what went wrong and what to do next.
  • Raise a ToolError for each problem your tool can run into. If you return the error message instead, the failure looks like a successful answer.
  • Choose Claude's next step by asking who can fix the problem.
  • Tell Claude not to retry when a failed call might have changed data. For example, if book_room times out after sending its request, the room may already be booked.
  • Catch the exceptions you expect, and replace them with your own error messages.