Give your MCP server a URL

Lesson 10 · 10 min

You can run your MCP server locally or at a public URL. Locally, Claude Code starts it on your own computer, so only you can use it. At a public URL, Claude Code and the Claude app can connect to it from other computers.

For example, a company's developers have built an MCP server that lets Claude find and book meeting rooms. So far, the MCP server runs locally, and only the developers use it in Claude Code.

The rest of the staff want to book rooms too, using the Claude app on the web or on a phone. But a web page or a phone app can't start an MCP server on someone's computer. So the developers switch the MCP server to HTTP and put it on a hosting service.

The company picks https://rooms.example.com/mcp as the MCP server's URL. An Owner of the company's Claude organization enters that URL in the organization settings, under Connectors. Each staff member then connects to the MCP server once, from their own list of connectors. After that, staff can book rooms by asking Claude in a chat.

To let other people use your MCP server, run it over HTTP, add sign-in, and host it at a public HTTPS URL.

What changes when an MCP server runs over HTTP

Switching to HTTP changes the transport, MCP's term for how an app and an MCP server exchange messages. To try HTTP on your own computer, you change only the mcp.run() line, which starts the MCP server. MCP has two main transports:

  1. The stdio transport, short for standard input and output, is what mcp.run() uses when you don't name a transport. Claude Code starts the MCP server on your computer for each session, and only you can use it.
  2. The Streamable HTTP transport uses a URL. You start the MCP server yourself, and an app connects to it at that URL. On your own computer, it's still only for you. On a hosting service, many people can use it.
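
Both transports carry the same JSON-RPC messages and differ in how they deliver them. Here is a minimal sketch of one message prepared for each transport. The two function names are hypothetical, and the sketch skips the request metadata headers that a real app includes on each POST request. It builds the HTTP request but doesn't send it.

```python
import json
from urllib.request import Request

# One JSON-RPC message that asks an MCP server for its tools.
message = {"jsonrpc": "2.0", "id": 1, "method": "tools/list"}


def frame_for_stdio(msg):
    """Hypothetical helper: one line of JSON for the server's standard input."""
    return (json.dumps(msg) + "\n").encode("utf-8")


def frame_for_http(msg, url):
    """Hypothetical helper: an unsent POST request to the server's URL."""
    return Request(
        url,
        data=json.dumps(msg).encode("utf-8"),
        headers={
            "Content-Type": "application/json",
            # The reply may come back as plain JSON or as an event stream.
            "Accept": "application/json, text/event-stream",
        },
        method="POST",
    )


line = frame_for_stdio(message)
request = frame_for_http(message, "https://rooms.example.com/mcp")
```

You don't write this code yourself, because the app and the SDK handle it. The message is the same in both cases, which is why your tools don't change when the transport does.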

Switch to HTTP in the MCP Python SDK

To switch the room booking MCP server to HTTP, the company's developers add one argument to mcp.run():

python
if __name__ == "__main__":
    # mcp is the MCP server object defined earlier in the same file.
    mcp.run(transport="streamable-http")
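
To keep using stdio while you test HTTP, one option is to pick the transport when the MCP server starts. This is a minimal sketch: the choose_transport function and the --http flag are hypothetical names, not part of the SDK.

```python
import argparse


def choose_transport(argv=None):
    """Hypothetical helper: return the transport name to pass to mcp.run()."""
    parser = argparse.ArgumentParser()
    # --http is a hypothetical flag for this sketch, not an SDK option.
    parser.add_argument("--http", action="store_true")
    args = parser.parse_args(argv)  # argv=None reads the real command line
    return "streamable-http" if args.http else "stdio"


# In your server file, you would then call:
#     mcp.run(transport=choose_transport())
```

With this variant, the start command needs --http to use HTTP. The rest of this lesson uses the simpler version with transport="streamable-http" written in directly.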

Before hosting the MCP server, one of the developers tests the change on their own computer. They run this command to start the MCP server and leave it running:

bash
python path/to/server.py

The MCP server is ready when the terminal shows this line:

plaintext
INFO:     Uvicorn running on http://127.0.0.1:8000 (Press CTRL+C to quit)

The MCP server's URL is the address in that line plus /mcp, the SDK's default path. The 127.0.0.1 part is the developer's own computer, which also goes by the name localhost. So the full URL is http://localhost:8000/mcp, where 8000 is the port. Only programs on the developer's computer can reach that URL, so nobody else can use the MCP server yet.
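
The rule of address plus path can be sketched in a few lines. The server_url function is a hypothetical name, and the sketch assumes the terminal line includes a port, as the Uvicorn line does.

```python
import re
from urllib.parse import urlsplit


def server_url(log_line, path="/mcp"):
    """Hypothetical helper: build the MCP server's URL from the startup line."""
    match = re.search(r"https?://\S+", log_line)
    if match is None:
        raise ValueError("no address found in the line")
    parts = urlsplit(match.group())
    # 127.0.0.1 and localhost both name this computer.
    host = "localhost" if parts.hostname == "127.0.0.1" else parts.hostname
    # Assumption: the address in the line always includes a port.
    return f"{parts.scheme}://{host}:{parts.port}{path}"


startup = "INFO:     Uvicorn running on http://127.0.0.1:8000 (Press CTRL+C to quit)"
print(server_url(startup))  # http://localhost:8000/mcp
```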

Connect Claude Code to the MCP server's URL

Claude Code runs on the same computer as the MCP server, so it can connect to the localhost URL. The first terminal is busy running the MCP server, so the developer opens a second terminal. There, they add the MCP server to Claude Code:

bash
claude mcp add --transport http rooms-http \
  http://localhost:8000/mcp

  • The --transport http option tells Claude Code that the MCP server uses Streamable HTTP.
  • The name rooms-http is the developer's choice. It differs from rooms, the name of the stdio version the developers already use.

Next, the developer runs claude mcp list to check the connection:

plaintext
rooms-http: http://localhost:8000/mcp (HTTP) - ✔ Connected

If the URL is missing /mcp, the same check shows an error instead:

plaintext
rooms-http: http://localhost:8000 (HTTP) - ✘ Failed to connect — MCP endpoint not found at http://localhost:8000. Check the URL in your MCP config.

Once the check shows Connected, the developer can start Claude Code in the second terminal and ask for a room.
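
If claude mcp list shows Failed to connect, two likely causes are a missing path and an MCP server that isn't running. Here is a minimal sketch that tells them apart. The diagnose function and its messages are hypothetical, and it assumes the default /mcp path.

```python
import socket
from urllib.parse import urlsplit


def diagnose(url, expected_path="/mcp", timeout=2.0):
    """Hypothetical helper: report the first problem found with an MCP URL."""
    parts = urlsplit(url)
    # Check the path first, since that needs no connection.
    if parts.path.rstrip("/") != expected_path:
        return f"wrong path: expected {expected_path}"
    # Fall back to the standard port when the URL doesn't name one.
    port = parts.port or (443 if parts.scheme == "https" else 80)
    try:
        # Open a plain TCP connection to see whether anything answers.
        with socket.create_connection((parts.hostname, port), timeout=timeout):
            return "path and port look fine"
    except OSError:
        return f"could not connect to port {port}"


print(diagnose("http://localhost:8000"))  # wrong path: expected /mcp
```

An open port only shows that some program is listening. It doesn't prove that the program is your MCP server, so claude mcp list is still the check to trust.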

Host the MCP server for the Claude app

The Claude app connects to remote MCP servers from Anthropic's cloud, not from your computer, so it can't reach localhost. The MCP server needs a public HTTPS URL instead. Unlike Claude Code, the Claude app connects only on the standard HTTPS port, so leave the port number out of that URL.
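
Going from the local URL to the public one changes three things: http becomes https, localhost becomes the public name, and the port goes away. A minimal sketch, where public_url is a hypothetical name and the hosting service is assumed to leave the path unchanged:

```python
from urllib.parse import urlsplit, urlunsplit


def public_url(local_url, hostname):
    """Hypothetical helper: turn a local test URL into a public HTTPS URL."""
    parts = urlsplit(local_url)
    # Using the bare hostname drops both localhost and the port number.
    # Assumption: the hosting service keeps the path as it is.
    return urlunsplit(("https", hostname, parts.path, parts.query, ""))


url = public_url("http://localhost:8000/mcp", "rooms.example.com")
print(url)  # https://rooms.example.com/mcp
```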

In the company's URL, rooms.example.com is the hostname. Hosting the MCP server there takes four steps, in the order below.

Add sign-in

Without sign-in, anyone who has the URL can book rooms. The lesson "Choose a sign-in option for your MCP server" explains the options.

Accept requests over the network

On a hosting service, requests reach the MCP server over the network, so the company's developers also set host and allowed_hosts:

python
from mcp.server.transport_security import TransportSecuritySettings

# Accept only requests sent to the public hostname, with or without a port.
security = TransportSecuritySettings(
    allowed_hosts=["rooms.example.com", "rooms.example.com:*"],
)

if __name__ == "__main__":
    # mcp is the MCP server object defined earlier in the same file.
    mcp.run(
        transport="streamable-http",
        host="0.0.0.0",  # listen on every network interface
        transport_security=security,
    )

  • The host="0.0.0.0" argument opens the MCP server to requests from the network. Without it, only programs on the same computer can reach the MCP server.
  • The allowed_hosts setting lists the MCP server's public hostname, and the SDK refuses requests sent to any other name. It doesn't replace sign-in, which still decides who can call the tools.
    • The ending :* matches any port number. The SDK's deployment guide says to list the public hostname both with and without that ending.
    • To run this code on your own computer too, add "localhost:*" to the list. When you run it there, leave out host="0.0.0.0" so that nobody else on your network can reach the MCP server.
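
A small model of the matching rule shows why the hostname appears twice in allowed_hosts. This is a sketch of the behavior described here, not the SDK's own code. The host_allowed function is a hypothetical name, and the sketch assumes the name being checked comes from the request's Host header.

```python
def host_allowed(host_header, allowed_hosts):
    """Hypothetical model of the check, not the SDK's implementation."""
    for allowed in allowed_hosts:
        if allowed.endswith(":*"):
            # "name:*" matches the name followed by a colon and a port number.
            prefix = allowed[:-1]  # keep the colon, drop the asterisk
            if host_header.startswith(prefix) and host_header[len(prefix):].isdigit():
                return True
        elif host_header == allowed:
            # An entry without ":*" must match exactly.
            return True
    return False


allowed = ["rooms.example.com", "rooms.example.com:*"]
print(host_allowed("rooms.example.com", allowed))       # True
print(host_allowed("rooms.example.com:8443", allowed))  # True
print(host_allowed("localhost:8000", allowed))          # False
```

On the standard HTTPS port, clients usually send the hostname with no port. In this model, only the plain entry matches that form, and only the :* entry matches a name that includes a port.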

Deploy to a hosting service

Deploy the code to a hosting service that handles HTTPS. The service passes each request on to the MCP server's port, which is 8000 by default in the SDK, so enter that port in the service's settings. The SDK's deployment guide covers the other settings.
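
Hosting services differ, but the hand-off often looks roughly like this sketch. The forward_target function and the internal address 10.0.0.5 are hypothetical. The sketch assumes the service forwards over plain HTTP and keeps both the path and the public hostname.

```python
from urllib.parse import urlsplit, urlunsplit

INTERNAL_HOST = "10.0.0.5"  # hypothetical address inside the hosting service


def forward_target(public_url, port=8000):
    """Hypothetical model: where a request goes, and the hostname it carries."""
    parts = urlsplit(public_url)
    # Assumption: the service handles HTTPS and forwards over plain HTTP.
    upstream = urlunsplit(
        ("http", f"{INTERNAL_HOST}:{port}", parts.path, parts.query, "")
    )
    # Assumption: the request still carries the public hostname.
    return upstream, parts.netloc


upstream, hostname = forward_target("https://rooms.example.com/mcp")
print(upstream)  # http://10.0.0.5:8000/mcp
print(hostname)  # rooms.example.com
```

Port 8000 appears only on the internal side, so the public URL doesn't need it. If your service replaces the public hostname with an internal one, that name won't match allowed_hosts, so check how your service forwards requests.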

Enter the URL in the Claude app

In the Claude app, open the Plugins page. Select Add, then Add custom connector, and enter https://rooms.example.com/mcp. That makes the MCP server a custom connector, the Claude app's name for an MCP server added by URL. On Team and Enterprise plans, an Owner of the organization enters the URL in the organization settings instead. Each person then connects to the MCP server and signs in.

Quick check

A school's MCP server lets Claude look up class schedules. In testing, Claude Code connected to it at http://localhost:8000/mcp. The MCP server now runs on a hosting service at the hostname classes.example.com, and its path hasn't changed. Which URL should the school enter in the Claude app?

Key takeaways

  • To switch your MCP server to HTTP, add transport="streamable-http" to mcp.run().
  • Your MCP server's URL needs its path, which is /mcp by default.
  • The Claude app connects from Anthropic's cloud, so your MCP server needs a public HTTPS URL.
  • Add sign-in before you host your MCP server, unless all your tools are safe for anyone to use.
  • When you host your MCP server, set host="0.0.0.0" and list its hostname in allowed_hosts.