Test MCP tools with the MCP Inspector

Lesson 3 · 10 min

A company's developers have built an MCP server so that staff can book meeting rooms by asking Claude. The MCP server has two tools, find_available_rooms and book_room. If either tool is broken, the developers want to find out before a staff member does. How should they test them?

The obvious test is to connect the room booking MCP server to Claude Code and ask Claude for a room. But that test exercises two parts at once on every request: Claude decides which tool to call and what inputs to send, and the MCP server does the work. A wrong answer could come from either part.

Suppose a developer asks for a room for six people at 10 a.m. tomorrow, and Claude replies that no room is available. To check that reply, the developer first has to find out which tool Claude called and which inputs Claude sent. Only then can the developer look at what find_available_rooms did with those inputs.

The MCP Inspector is a testing tool made by the maintainers of MCP. The developers use it on their own computers, in a web browser or on the command line.

With the Inspector, the developers take Claude's place. They work from the same list of tools that Claude would see, and they choose a tool and its inputs themselves. The MCP server then sends them exactly the result it would send Claude. So if find_available_rooms misses an available room, the bug is in the MCP server.
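
To see why fixed inputs help, here is a minimal sketch of the logic a tool like find_available_rooms might contain. It is plain Python, not the developers' actual tool. Room 101, the bookings, and the way they are stored are all hypothetical.

```python
from datetime import date

# Hypothetical data: Room 101 and the booking are made up for this sketch.
ROOMS = [
    {"id": 1, "name": "Room 101", "seats": 6},
    {"id": 3, "name": "Room 215", "seats": 12},
]
BOOKINGS = {(1, date(2027, 3, 2), 10)}  # (room ID, day, hour)


def find_available_rooms(day: date, hour: int, people: int) -> list:
    """Return the rooms that are big enough and not booked at that hour."""
    return [
        room
        for room in ROOMS
        if room["seats"] >= people and (room["id"], day, hour) not in BOOKINGS
    ]


# The developer chooses the inputs, so the correct answer is known in advance.
print(find_available_rooms(date(2027, 3, 2), 10, 6))
# [{'id': 3, 'name': 'Room 215', 'seats': 12}]
```

If the seat check used > instead of >=, a request for six people at 11 a.m. would leave out Room 101. Because the developer picked those inputs, the missing room points straight at the tool's code.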

Call each tool yourself in the MCP Inspector before you connect an MCP server to Claude.

Connect the MCP Inspector to a local MCP server

To connect the MCP Inspector to a local MCP server, give the Inspector the command that starts the MCP server. The Inspector then starts the MCP server itself and talks to it over MCP, just as Claude Code does.

For a Python MCP server like the room booking one, that command is python followed by the path to the server's file:

```bash
npx @modelcontextprotocol/inspector python path/to/server.py
```

Run this command in the virtual environment where you installed the MCP Python SDK.
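
The virtual environment matters because the word python in that command has to lead to an interpreter that has the SDK installed. This small sketch checks that before you start the Inspector. The can_import helper is hypothetical.

```python
import shutil
import subprocess


def can_import(module: str, command: str = "python") -> bool:
    """Hypothetical helper: can the interpreter behind `command` import `module`?"""
    interpreter = shutil.which(command)
    if interpreter is None:
        return False
    result = subprocess.run(
        [interpreter, "-c", f"import {module}"], capture_output=True
    )
    return result.returncode == 0


# The MCP Python SDK is imported under the name mcp.
print("python resolves to:", shutil.which("python"))
print("MCP Python SDK found:", can_import("mcp"))
```

If the SDK isn't found, activate the virtual environment and run the check again.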

Node.js comes with the npx command, which downloads and starts the Inspector in one step. You don't install the Inspector first. The Inspector needs a recent version of Node.js, as listed in the Inspector's documentation.

If your MCP server reads an API key from an environment variable, such as ROOMS_API_KEY, add -e ROOMS_API_KEY=YOUR_KEY to the end of the npx command. Setting the variable in your terminal isn't enough, because the Inspector doesn't pass that variable on to the MCP server. Use -e for any other environment variable that your MCP server reads, such as the URL of a test API. Pointing the MCP server at a test API keeps calls to book_room from creating real bookings.
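
A program that starts another program chooses which environment variables to hand over. This sketch imitates that behavior with a one-line stand-in for the MCP server. It isn't the Inspector's code, and the short list of variables it passes on is the sketch's own.

```python
import os
import subprocess
import sys

# Hypothetical stand-in for an MCP server: it prints the key it received.
SERVER = "import os; print(os.environ.get('ROOMS_API_KEY', 'missing'))"

# The sketch's own list of variables to hand over. ROOMS_API_KEY isn't on it.
PASSED_ON = ("PATH", "HOME", "SYSTEMROOT", "LD_LIBRARY_PATH")


def start_server(extra_env: dict) -> str:
    """Start the stand-in server with a limited environment and return its output."""
    env = {name: os.environ[name] for name in PASSED_ON if name in os.environ}
    env.update(extra_env)  # plays the role of -e NAME=VALUE
    result = subprocess.run(
        [sys.executable, "-c", SERVER],
        env=env, capture_output=True, text=True, check=True,
    )
    return result.stdout.strip()


os.environ["ROOMS_API_KEY"] = "set-in-terminal"
print(start_server({}))                             # missing
print(start_server({"ROOMS_API_KEY": "YOUR_KEY"}))  # YOUR_KEY
```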

Once connected, the Inspector lets you:

  • list the MCP server's tools
  • call any tool with inputs you choose
  • read exactly what the MCP server sends back
  • see the MCP server's log, which helps when a call fails

The Inspector opens in a web browser by default. Adding --cli after inspector gives you the same abilities on the command line, one request at a time.
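
Because each command-line run sends one request, it fits easily into a script. Here is a minimal sketch that builds such a command. The helper name is hypothetical, and tools/list is the MCP method for listing tools.

```python
import shlex
from typing import Optional


def inspector_command(
    server_path: str,
    method: str,
    tool: Optional[str] = None,
    tool_args: Optional[dict] = None,
) -> list:
    """Hypothetical helper: build one command-line request to the Inspector."""
    command = [
        "npx", "@modelcontextprotocol/inspector", "--cli",
        "python", server_path, "--method", method,
    ]
    if tool is not None:
        command += ["--tool-name", tool]
    for name, value in (tool_args or {}).items():
        command += ["--tool-arg", f"{name}={value}"]
    return command


print(shlex.join(inspector_command("path/to/server.py", "tools/list")))
# npx @modelcontextprotocol/inspector --cli python path/to/server.py --method tools/list
```

Running the command would start the MCP server and send that one request.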

List the tools and call one yourself

The Inspector's Tools tab shows the MCP server's list of tools and the result of each call. On the command line, the Inspector prints both.

Once the developers connect the MCP server to Claude Code, Claude chooses from the same list of tools. Each time Claude calls a tool, it gets the same result that the Inspector shows. So read the list and the results the way Claude would, in two steps:

  1. Read the list of tools. Claude decides which tool to call by reading each tool's name and description. Check that every tool you wrote appears in the list and that each description says clearly what that tool does.
  2. Call each tool with inputs from a real request. Pick something staff would ask, such as a room for six people at 10 a.m. Then send the inputs that Claude would choose for that request. The result that the MCP server sends back should give Claude what it needs to answer the person who asked.
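
Part of step 1 can be automated. This sketch assumes the list has the shape MCP uses for tools, an object whose tools field holds each tool's name and description. The check_tool_list helper and the sample list are hypothetical.

```python
EXPECTED_TOOLS = {"find_available_rooms", "book_room"}


def check_tool_list(result: dict, expected: set) -> list:
    """Hypothetical helper: report missing tools and empty descriptions."""
    tools = {tool["name"]: tool for tool in result["tools"]}
    problems = [f"{name} is missing" for name in sorted(expected - set(tools))]
    for name, tool in tools.items():
        if not (tool.get("description") or "").strip():
            problems.append(f"{name} has no description")
    return problems


# Hypothetical list of tools, trimmed to the two fields the check reads.
sample = {
    "tools": [
        {
            "name": "find_available_rooms",
            "description": "List the free rooms for a day, an hour, and a group size.",
        },
        {"name": "book_room"},
    ]
}
print(check_tool_list(sample, EXPECTED_TOOLS))  # ['book_room has no description']
```

A script can only confirm that a description exists. Whether the description is clear still takes a person reading it.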

Here is the call to find_available_rooms for a room for six people at 10 a.m. on March 2, 2027, sent from the command line:

```bash
npx @modelcontextprotocol/inspector --cli python path/to/server.py \
  --method tools/call --tool-name find_available_rooms \
  --tool-arg day=2027-03-02 --tool-arg hour=10 --tool-arg people=6
```

The Inspector prints what the MCP server sends back:

```json
{
  "content": [
    {
      "type": "text",
      "text": "{\"available_rooms\":[{\"id\":3,\"name\":\"Room 215\",\"seats\":12}]}"
    }
  ],
  "structuredContent": {
    "available_rooms": [
      {
        "id": 3,
        "name": "Room 215",
        "seats": 12
      }
    ]
  },
  "isError": false
}
```

The MCP server found one available room: Room 215, which seats 12. The line "isError": false means the call worked.

The MCP Python SDK sends the list of available rooms in two fields, so Room 215's details appear twice:

  • The structuredContent field has the list as JSON.
  • The content field has the same JSON as text, for apps that read only content.
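
As a sketch of how the two fields relate, this code reads the same result either way. The available_rooms helper is hypothetical, and it assumes that the first item in content is the text item.

```python
import json

# The result of the find_available_rooms call, as a Python dictionary.
result = {
    "content": [
        {
            "type": "text",
            "text": '{"available_rooms":[{"id":3,"name":"Room 215","seats":12}]}',
        }
    ],
    "structuredContent": {
        "available_rooms": [{"id": 3, "name": "Room 215", "seats": 12}]
    },
    "isError": False,
}


def available_rooms(result: dict) -> list:
    """Hypothetical helper: prefer structuredContent, fall back to content."""
    text = result["content"][0]["text"]  # assumption: the first item is text
    if result.get("isError"):
        raise RuntimeError(text)
    if "structuredContent" in result:
        return result["structuredContent"]["available_rooms"]
    return json.loads(text)["available_rooms"]


# An app that reads only content still gets the same rooms.
content_only = {"content": result["content"], "isError": False}
print(available_rooms(result) == available_rooms(content_only))  # True
```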

Find the cause of a failed tool call

When a tool call fails, Claude gets an error message from the MCP server. To read those error messages before a staff member runs into one, the developers make each tool fail on purpose. What the Inspector shows for each failure tells them where to look for the cause.

They break the room booking MCP server in four ways:

  1. A day input that isn't a date, such as tomorrow.
    • The Inspector shows an error message that names day.
    • The cause is in the error message: day should be a valid date.
  2. A booking for a room that doesn't exist, such as room 7.
    • The Inspector shows the error message that the developers wrote for book_room.
    • The cause is in the error message: "No room has the ID 7".
  3. A booking API that's down.
    • The Inspector shows only "Error executing tool find_available_rooms".
    • The cause is in the MCP server's log: "All connection attempts failed".
  4. A typo in the command that starts the MCP server.
    • The Inspector shows no result, only "Connection closed".
    • The cause is in that command.
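
The first three failures can be imitated in plain Python. This is a rough model of the behavior described above, not the MCP Python SDK's code. ToolFailure, call_tool, and the room_id input are hypothetical names, and the message for a bad day is simplified.

```python
import logging
from datetime import date

logging.basicConfig()  # sends log records to standard error
log = logging.getLogger("rooms")


class ToolFailure(Exception):
    """Hypothetical: an expected failure whose message is returned to the caller."""


def find_available_rooms(day: str) -> str:
    try:
        date.fromisoformat(day)
    except ValueError:
        raise ToolFailure("day should be a valid date") from None
    # Pretend that the booking API is down.
    raise ConnectionError("All connection attempts failed")


def book_room(room_id: int) -> str:  # room_id is a hypothetical input name
    if room_id != 3:  # only Room 215 exists in this sketch
        raise ToolFailure(f"No room has the ID {room_id}")
    return "Booked Room 215"


def call_tool(tool, **inputs) -> dict:
    """Hypothetical: run a tool and wrap the outcome as a tool result."""
    try:
        text, is_error = tool(**inputs), False
    except ToolFailure as error:
        text, is_error = str(error), True  # the cause is in the message
    except Exception:
        log.exception("%s failed", tool.__name__)  # the cause is only in the log
        text, is_error = f"Error executing tool {tool.__name__}", True
    return {"content": [{"type": "text", "text": text}], "isError": is_error}


for result in (
    call_tool(find_available_rooms, day="tomorrow"),
    call_tool(book_room, room_id=7),
    call_tool(find_available_rooms, day="2027-03-02"),
):
    print(result["content"][0]["text"])
# day should be a valid date
# No room has the ID 7
# Error executing tool find_available_rooms
```

The fourth failure has no place in this model. The MCP server never starts, so no tool runs and no result comes back.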

In the browser, the Inspector shows the MCP server's log in its Console tab. On the command line, the log appears in the terminal.
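
With MCP's stdio transport, an MCP server's standard output carries MCP messages, so its log belongs on standard error. This sketch shows the two streams staying separate. It assumes that the log the Inspector shows is the MCP server's standard error, and the stand-in server is hypothetical.

```python
import json
import subprocess
import sys

# Hypothetical stand-in server: one log line, then one JSON-RPC response.
SERVER = """
import json, logging, sys
logging.basicConfig(stream=sys.stderr, format="%(message)s")
logging.error("All connection attempts failed")
content = [{"type": "text", "text": "Error executing tool find_available_rooms"}]
reply = {"jsonrpc": "2.0", "id": 1, "result": {"content": content, "isError": True}}
print(json.dumps(reply))
"""

run = subprocess.run(
    [sys.executable, "-c", SERVER], capture_output=True, text=True, check=True
)
message = json.loads(run.stdout)  # what the caller receives
server_log = run.stderr.strip()   # assumption: this is what the Inspector shows as the log

print(message["result"]["content"][0]["text"])  # Error executing tool find_available_rooms
print(server_log)                               # All connection attempts failed
```

A stray print call in a real tool would write to standard output and mix with the MCP messages, so use logging instead.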

Quick check

A developer at a delivery company makes an order tracking MCP server fail on purpose. When they call track_order, the MCP Inspector shows isError: true and only the text "Error executing tool track_order". Where should they look for the cause?

Test with the protocol version that Claude Code uses

To take Claude's place fully, the developers have to connect the Inspector to the MCP server the way Claude Code connects. MCP has versions, each named by a date. The Inspector and Claude Code don't always use the same one. Recent releases of Claude Code ask each MCP server for the 2026-07-28 version and use it if the MCP server supports it. By default, the Inspector uses the version before that one: 2025-11-25.

The developers test the room booking MCP server again with the 2026-07-28 version, which the Inspector calls "modern". They add --protocol-era modern to the command that starts the Inspector:

```bash
npx @modelcontextprotocol/inspector --protocol-era modern python path/to/server.py
```

The same flag works in command-line mode, where it goes after --cli. The room booking MCP server returns the same results with both versions.
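
One way to run that comparison is to send the same call with each version and compare the results. In this sketch, the function names are hypothetical, and run_inspector assumes that the Inspector prints only the JSON result to standard output.

```python
import json
import subprocess

CALL = [
    "--method", "tools/call", "--tool-name", "find_available_rooms",
    "--tool-arg", "day=2027-03-02", "--tool-arg", "hour=10", "--tool-arg", "people=6",
]


def command_for(modern: bool) -> list:
    """Hypothetical helper: build the call, with or without the modern flag."""
    era = ["--protocol-era", "modern"] if modern else []
    return [
        "npx", "@modelcontextprotocol/inspector", "--cli", *era,
        "python", "path/to/server.py", *CALL,
    ]


def run_inspector(command: list) -> dict:
    # Assumption: standard output holds only the JSON result.
    result = subprocess.run(command, capture_output=True, text=True)
    return json.loads(result.stdout)


def same_result_in_both_versions(run=run_inspector) -> bool:
    """Send the call once per version and compare the tool's output."""
    default_result = run(command_for(modern=False))
    modern_result = run(command_for(modern=True))
    fields = ("content", "structuredContent", "isError")
    return all(default_result.get(f) == modern_result.get(f) for f in fields)
```

Calling same_result_in_both_versions() starts the Inspector twice. It compares only the three fields that carry the tool's output, so any other field that differs between versions doesn't count as a mismatch.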

Key takeaways

  • Call each tool yourself in the MCP Inspector before you connect your MCP server to Claude.
  • Read each tool's name and description the way Claude would, because they decide which tool gets called.
  • Point your MCP server at test data before you call any tool that changes data.
  • Make each tool fail on purpose to see the error message Claude would get.
  • When a failed call doesn't say why, look in your MCP server's log.
  • Test with the version of MCP that Claude Code uses.