Write descriptions for your MCP tools

Lesson 5 · 10 min

Claude can call your MCP tools but never sees the code those tools run. Instead, Claude reads each tool's name, description, and inputs. From those alone, Claude chooses a tool and decides what values to give it, such as which day and hour to search.

To see what that's like, pretend you're Claude. You're connected to a company's MCP server for booking meeting rooms. A staff member tells you, "I need a room with a projector. Six of us are meeting at 2 p.m. tomorrow." You have a tool called find_available_rooms. Here's all you know about it:

  • Description: "Find rooms that are available for one hour and seat enough people."
  • Inputs (the values you give the tool): day (a date), hour (a whole number), and people (a whole number)

Is this the right tool for finding a room with a projector? And for 2 p.m., do you set hour to 2 or 14?

You have to guess. Even worse, if you guess wrong, no error message warns you. As it turns out, the tool doesn't check equipment, and it takes 2 to mean two in the morning. So you could offer the staff member a room with no projector, then book it for two in the morning.
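
Here's a minimal sketch of how the wrong guess can pass silently. It assumes a simple in-memory version of the tool: the ROOMS and BOOKED data, the date, and the function body are made up for illustration.

```python
from datetime import date

# Hypothetical data: one room, already booked at 14:00 (2 p.m.) on one day.
ROOMS = [{"id": "r1", "name": "Boardroom", "seats": 8}]
BOOKED = {("r1", date(2025, 6, 3), 14)}


def find_available_rooms(day: date, hour: int, people: int = 1) -> list[dict]:
    """Assumed logic: keep rooms that seat enough people and aren't booked."""
    return [
        room
        for room in ROOMS
        if room["seats"] >= people and (room["id"], day, hour) not in BOOKED
    ]


meeting_day = date(2025, 6, 3)
wrong_guess = find_available_rooms(meeting_day, hour=2, people=6)  # 2 a.m.
right_guess = find_available_rooms(meeting_day, hour=14, people=6)  # 2 p.m.

print(wrong_guess)  # [{'id': 'r1', 'name': 'Boardroom', 'seats': 8}]
print(right_guess)  # []
```

Both calls succeed. The wrong guess even looks like the better result, because it returns a room that is actually taken at 2 p.m.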

The tool's developer knew that the tool doesn't check equipment and that hour uses a 24-hour clock. But the developer didn't think to put either fact in the description. A few more sentences would save Claude from guessing.

For each tool, write down what it does, when to use it, what it can't do, and which values each input expects.

Put the tool description in the docstring

With the MCP Python SDK, you write each tool as a Python function. The SDK builds the tool definition that Claude reads from three parts of that function. Here's the top of find_available_rooms:

python
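from datetime import date
from typing import Any
from mcp.server import MCPServer  # import path in version 2 of the SDK

mcp = MCPServer("meeting-rooms")  # the server name is a placeholder

@mcp.tool()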
async def find_available_rooms(
    day: date, hour: int, people: int = 1
) -> dict[str, Any]:
    """Find rooms that are available for one hour and seat enough people."""
    ...

And here are the main parts of the tool definition that the SDK builds from it:

json
{
  "name": "find_available_rooms",
  "description": "Find rooms that are available for one hour and seat enough people.",
  "inputSchema": {
    "properties": {
      "day": {"format": "date", "type": "string"},
      "hour": {"type": "integer"},
      "people": {"default": 1, "type": "integer"}
    },
    "required": ["day", "hour"],
    "type": "object"
  }
}

Each part of the definition comes from one part of the function:

  1. The function's name becomes the tool's name.
  2. The docstring (the text in triple quotes) becomes the description.
  3. The inputs and their type hints become the inputSchema. A type hint, such as int in hour: int, says what kind of value an input takes.
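
To make that mapping concrete, here's a rough sketch that uses only Python's standard library. It isn't the SDK's code: build_definition and JSON_TYPES are hypothetical, and the type map covers only the two types this function uses.

```python
import inspect
from datetime import date
from typing import Any, Callable, get_type_hints

# Assumption: a tiny type map that covers only this example's type hints.
JSON_TYPES = {
    int: {"type": "integer"},
    date: {"type": "string", "format": "date"},
}


def build_definition(func: Callable[..., Any]) -> dict[str, Any]:
    """Hypothetical helper (not part of the SDK) that describes a function."""
    hints = get_type_hints(func)
    properties, required = {}, []
    for name, param in inspect.signature(func).parameters.items():
        prop = dict(JSON_TYPES[hints[name]])  # type hint -> JSON type
        if param.default is inspect.Parameter.empty:
            required.append(name)  # no default, so a value must be given
        else:
            prop["default"] = param.default
        properties[name] = prop
    return {
        "name": func.__name__,  # 1. function name
        "description": inspect.getdoc(func),  # 2. docstring
        "inputSchema": {  # 3. inputs and type hints
            "type": "object",
            "properties": properties,
            "required": required,
        },
    }


async def find_available_rooms(
    day: date, hour: int, people: int = 1
) -> dict[str, Any]:
    """Find rooms that are available for one hour and seat enough people."""
    ...


definition = build_definition(find_available_rooms)
print(definition["name"])  # find_available_rooms
print(definition["inputSchema"]["properties"]["hour"])  # {'type': 'integer'}
```

Nothing from the function's body ends up in the definition, so comments and logic inside the body never reach Claude.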

So the docstring is where you tell Claude about the tool, such as the fact that it doesn't check equipment. The type hints are where you tell Claude about each input, such as the 24-hour clock for hour. The next two sections show what to write in each place.

Decide what the tool description should say

When someone asks Claude for something, Claude reads each tool's description to decide which tool, if any, can help. It's tempting to say what the tool does and stop there. But a good description tells Claude three things:

  • What it does: the job the tool performs, such as finding available rooms.
  • When to use it: the situations where this tool is the right choice, and the ones where Claude should use another tool or none.
  • What it can't do: the limits Claude can't see for itself, such as information the tool doesn't return.

Anthropic's guide to defining tools recommends at least three or four sentences per description.
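
If you have many tools, a quick automated check can flag descriptions that look too thin. Here's a rough sketch. The review_description function is hypothetical, and its keyword rules are assumptions that only hint at what might be missing.

```python
import re


def review_description(description: str) -> list[str]:
    """Hypothetical check: return warnings about a tool description."""
    warnings = []
    text = description.strip().lower()

    # Assumption: a sentence ends in ., !, or ? followed by whitespace or the end.
    if len(re.findall(r"[.!?](?:\s|$)", text)) < 3:
        warnings.append("Has fewer than three sentences.")
    # Assumption: usage advice contains the phrase "use this tool".
    if "use this tool" not in text:
        warnings.append("May not say when to use the tool.")
    # Assumption: limits are usually phrased with a negative word.
    if not re.search(r"\b(no|not|cannot|can't|doesn't)\b", text):
        warnings.append("May not say what the tool can't do.")
    return warnings


short = "Find rooms that are available for one hour and seat enough people."
for warning in review_description(short):
    print(warning)
```

The one-line description triggers all three warnings. A check like this is easy to fool (an abbreviation such as "p.m." counts as a sentence end), so treat it as a prompt to reread the description, not as proof that it's good.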

To find what your description is missing, try it against things people are likely to ask Claude. For example, here are three things a staff member might ask. Each one shows a sentence to add to the description of find_available_rooms:

  1. "Book me a room for six people."
    • Claude might call book_room first, without the room ID that only find_available_rooms provides.
    • Add: Use this tool to get a valid room ID before calling book_room.
  2. "Who booked the boardroom at 2 p.m.?"
    • Claude might call find_available_rooms, which shows only rooms that nobody has booked.
    • Add: Do not use this tool to see who booked a room.
  3. "Find me a room with a projector."
    • Claude might assume the rooms that come back have projectors.
    • Add: It returns each room's ID, name, and seat count but no equipment details.

With those three sentences added, the docstring reads:

python
"""Find rooms that are available for one hour and seat enough people.

Use this tool to get a valid room ID before calling book_room.
Do not use this tool to see who booked a room.
It returns each room's ID, name, and seat count but no equipment details.
"""

When a staff member asks for a room with a projector, Claude no longer has to guess. Claude can list the available rooms and explain that the tool doesn't show which ones have projectors.
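
A description only helps if it matches what the tool returns. Here's a minimal sketch that puts the full docstring on a function and shows its output. The ROOMS data and the function body are assumptions, and the @mcp.tool() decorator is left off so the sketch runs on its own.

```python
import asyncio
from datetime import date
from typing import Any

# Hypothetical data: the server may know about projectors even if the tool hides them.
ROOMS = [
    {"id": 1, "name": "Boardroom", "seats": 8, "projector": True},
    {"id": 2, "name": "Nook", "seats": 2, "projector": False},
]


async def find_available_rooms(
    day: date, hour: int, people: int = 1
) -> dict[str, Any]:
    """Find rooms that are available for one hour and seat enough people.

    Use this tool to get a valid room ID before calling book_room.
    Do not use this tool to see who booked a room.
    It returns each room's ID, name, and seat count but no equipment details.
    """
    # Assumption: nothing is booked, so day and hour don't filter any rooms here.
    rooms = [
        {"id": room["id"], "name": room["name"], "seats": room["seats"]}
        for room in ROOMS
        if room["seats"] >= people
    ]
    return {"available_rooms": rooms}


result = asyncio.run(find_available_rooms(date(2025, 6, 3), hour=14, people=6))
print(result)  # {'available_rooms': [{'id': 1, 'name': 'Boardroom', 'seats': 8}]}
```

The output has exactly the three fields the docstring names. If you later change what a tool returns, update its docstring in the same change.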

Quick check

An online store's MCP server has a tool with a one-line description: "Search a customer's orders." A customer asks Claude, "What did I order two years ago?" All three sentences below are true of the tool. Which one should you add to the description to help Claude respond?

Describe each input

A tool's inputs are the values Claude gives it on each call, such as day, hour, and people for find_available_rooms. Each input has a type, the kind of value it takes, such as a date or a whole number. But the type doesn't say how Claude should pick the value. The type hint hour: int says only that the hour is a whole number. It doesn't say whether the hours run from 1 to 12 or from 0 to 23, so for 2 p.m. Claude could send 2 or 14.

To fix that, give hour a description that says which range it uses. Compare two possible descriptions:

  1. "The hour." This description repeats the input's name, so 2 p.m. could still be 2 or 14.
  2. "Start hour on a 24-hour clock (2 p.m. is 14)." A 24-hour clock runs from 0 to 23, and the example shows that 2 p.m. is 14, so Claude has only one choice.

Add the second description to the type hint for hour:

python
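from datetime import date
from typing import Annotated, Any
from mcp.server import MCPServer  # import path in version 2 of the SDK
from pydantic import Field

mcp = MCPServer("meeting-rooms")  # the server name is a placeholder

@mcp.tool()
async def find_available_rooms(
    day: date,
    hour: Annotated[
        int, Field(description="Start hour on a 24-hour clock (2 p.m. is 14).")
    ],
    people: int = 1,
) -> dict[str, Any]:
    ...  # docstring and body unchanged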

This is the pattern the MCP Python SDK's docs use to describe an input: wrap the type in Annotated and add a Pydantic Field with a description. The type stays int, and Claude sees the description next to it in the tool definition:

json
"hour": {
  "description": "Start hour on a 24-hour clock (2 p.m. is 14).",
  "type": "integer"
}
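
Here's a small standard-library sketch of why the type stays int. Annotated keeps the type and any extra information side by side, so a library can read both. As a simplifying assumption, a plain string stands in for Field, and the function keeps only the hour input.

```python
from typing import Annotated, get_args, get_type_hints


# Assumption: a plain string stands in for Pydantic's Field(description=...).
def find_available_rooms(
    hour: Annotated[int, "Start hour on a 24-hour clock (2 p.m. is 14)."],
) -> None:
    ...


# By default, get_type_hints drops the extra information and returns the type.
plain_type = get_type_hints(find_available_rooms)["hour"]
print(plain_type)  # <class 'int'>

# With include_extras=True, the type and its description are both available.
annotated = get_type_hints(find_available_rooms, include_extras=True)["hour"]
base_type, description = get_args(annotated)
print(description)  # Start hour on a 24-hour clock (2 p.m. is 14).
```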

You'd describe day and people the same way. In your own tools, take particular care with inputs that have a unit or a format:

  • A duration could be in minutes or hours.
  • A price could be in dollars or cents.
  • A country could be a name (Germany) or a code (DE).
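
Here's one way those descriptions might read, assuming Pydantic v2. The ExampleInputs model, the chosen units, and the wording of each description are hypothetical. The model only groups the inputs so you can print the schema Pydantic generates.

```python
from datetime import date
from typing import Annotated

from pydantic import BaseModel, Field


class ExampleInputs(BaseModel):
    """Hypothetical inputs; the units and formats below are assumptions."""

    day: Annotated[date, Field(description="Meeting date as YYYY-MM-DD.")]
    duration: Annotated[int, Field(description="Length in minutes (1.5 hours is 90).")]
    price: Annotated[int, Field(description="Price in US cents ($12.50 is 1250).")]
    country: Annotated[str, Field(description="Two-letter code (Germany is DE).")]
    people: Annotated[int, Field(description="Number of people to seat.")] = 1


# Each description appears next to its input's type in the JSON schema.
properties = ExampleInputs.model_json_schema()["properties"]
for name, schema in properties.items():
    print(f"{name} ({schema['type']}): {schema['description']}")
```

The duration, price, and country descriptions each name the unit or format and give one worked example, just like the description for hour.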

You can also give an input a minimum (ge, for "greater than or equal to") and a maximum (le, for "less than or equal to"), such as 0 and 23 for hour. Put both limits in the same Field as the description: Field(ge=0, le=23, description="..."). Claude then sees the limits as minimum and maximum in the tool definition, and the SDK rejects any value outside them.
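
Here's a minimal sketch of those limits in action, assuming Pydantic v2. It uses Pydantic's TypeAdapter directly instead of a running MCP server, and the Hour alias and is_valid_hour helper are hypothetical.

```python
from typing import Annotated

from pydantic import Field, TypeAdapter, ValidationError

# Hypothetical alias that holds the type, the limits, and the description.
Hour = Annotated[
    int,
    Field(ge=0, le=23, description="Start hour on a 24-hour clock (2 p.m. is 14)."),
]
adapter = TypeAdapter(Hour)

# ge and le appear as minimum and maximum in the JSON schema.
schema = adapter.json_schema()
print(schema["minimum"], schema["maximum"])  # 0 23


def is_valid_hour(value: int) -> bool:
    """Hypothetical helper: return True if the value is within the limits."""
    try:
        adapter.validate_python(value)
    except ValidationError:
        return False
    return True


print(is_valid_hour(14))  # True
print(is_valid_hour(24))  # False
print(is_valid_hour(2))  # True
```

Notice that 2 still passes, because 2 a.m. is a valid hour. Limits catch impossible values, but only the description tells Claude that 2 p.m. is 14.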

Key takeaways

  • Describe each tool in its docstring, because the docstring becomes the description Claude reads.
  • Say what each tool does, when to use it, and what it can't do.
  • Describe each input so Claude knows exactly which value to give it.
  • Check your descriptions against what people really ask Claude, to find where Claude would have to guess.